---
title: Check which end customers are eligible
url: https://platform.claude.com/docs/en/manage-claude/user-profiles/check-eligibility
description: Find out which end customers meet Anthropic's eligibility criteria for zero data retention, from criteria in writing or the eligibility list.
---

Before you [offer zero data retention (ZDR)](https://platform.claude.com/docs/en/manage-claude/user-profiles/offer-zero-data-retention) to your customers (“end customers”), check which of them are eligible. End customers are eligible if they have a direct agreement with you and meet Anthropic’s eligibility criteria. This check applies to [certain models](https://platform.claude.com/docs/en/manage-claude/api-and-data-retention#model-specific-data-retention-requirements). On the models it covers, you must use standard data retention for end customers who aren’t eligible.

If Anthropic told you that your end customers apply to Anthropic directly, follow [Let end customers apply for zero data retention](https://platform.claude.com/docs/en/manage-claude/user-profiles/end-customer-applications) instead.

The work has three parts. First, check your end customers against Anthropic’s criteria, for example by matching them against Anthropic’s eligibility list on your own systems. Then, [separate eligible traffic](https://platform.claude.com/docs/en/manage-claude/user-profiles/check-eligibility#separate-eligible-traffic) from other traffic. Finally, after you create user profiles, mark the eligible end customers.

Complete the steps on this page before you offer an end customer ZDR on these models. If Anthropic has given you a later date for a specific model, complete the steps for that model by that date instead. You might still need to [accept the terms](https://platform.claude.com/docs/en/manage-claude/user-profiles/check-eligibility#accept-the-terms) before that date.

## Before you begin

You need the following:

* **[Legacy ZDR](https://platform.claude.com/docs/en/manage-claude/api-and-data-retention#zero-data-retention-zdr-scope), if you separate traffic by workspace:** If you don’t have it or aren’t sure, see [If you don’t have Legacy ZDR](https://platform.claude.com/docs/en/manage-claude/user-profiles/check-eligibility#without-legacy-zdr).
* **Accepted terms:** You get the list only after your company accepts the **Platform Zero Data Retention terms**. See [Accept the terms](https://platform.claude.com/docs/en/manage-claude/user-profiles/check-eligibility#accept-the-terms).
* **A list of your end customers:** Include the legal name and primary domain of each company.
* **A user profile for each end customer you mark:** See [Create user profiles and attribute requests](https://platform.claude.com/docs/en/manage-claude/user-profiles/attribute-requests).
* **Credentials:** On your own machine, use [CLI sign-in](https://platform.claude.com/docs/en/cli-sdks-libraries/cli/authentication). For a workload, use a [Workload Identity Federation token](https://platform.claude.com/docs/en/manage-claude/workload-identity-federation#set-up-federation) with the `workspace:developer` scope. The credential needs the [developer role or higher](https://platform.claude.com/docs/en/manage-claude/user-profiles/attribute-requests#which-role-a-credential-needs).

To have Claude Code write the code for this check, run `claude update`. Then, run the following prompt in the repository that builds your requests. The prompt doesn’t work when telemetry is off, or when Claude Code runs through a cloud platform or a [Claude apps gateway](https://code.claude.com/docs/en/claude-apps-gateway). Don’t paste end-customer names or the list into Claude Code.

```text
/claude-api customer-zdr-eligibility
```

### Accept the terms

Accepting the **Platform Zero Data Retention terms** too early can give ZDR to end customers who aren’t eligible. Before you accept, read [Separate eligible traffic](https://platform.claude.com/docs/en/manage-claude/user-profiles/check-eligibility#separate-eligible-traffic).

An admin of the organization that creates your user profiles accepts the terms under **Programs** in the Verification Portal. How to open the portal depends on where that organization is:

* **The Claude API:** Sign in to the [Verification Portal](https://portal.anthropic.com/programs/platform-terms) and select the organization. If you use Amazon Bedrock, [start in AWS](https://platform.claude.com/docs/en/manage-claude/user-profiles/offer-zero-data-retention?cloud=aws_bedrock#set-up-zdr) instead.
* **Claude Platform on AWS:** [Sign in to the Claude Console from AWS](https://platform.claude.com/docs/en/build-with-claude/claude-platform-on-aws#signing-in) with the **Admin** role. Then, on the [Grants or Programs](https://platform.claude.com/settings/grants) page, click **Open Verification Portal**.
* **Claude Models on Google Cloud (Anthropic managed):** [Open the Claude Console from Google Cloud](https://platform.claude.com/docs/en/build-with-claude/claude-models-on-google-cloud/anthropic-managed#using-the-claude-console). Then, on the [Grants or Programs](https://platform.claude.com/settings/grants) page, click **Open Verification Portal**.

If you offer ZDR from more than one organization, separate the traffic in all of them before you accept, because accepting in one linked organization can also turn on ZDR in the others. Accept the terms in each organization unless [your organizations are linked](https://platform.claude.com/docs/en/manage-claude/user-profiles/check-eligibility#linked-organizations).

Ask your account team before you continue in these cases:

* You accepted ZDR terms earlier or have only [non-promptable offerings](https://platform.claude.com/docs/en/manage-claude/user-profiles/check-eligibility#if-your-end-users-cant-prompt-the-model). You might not need these terms.
* The portal doesn’t show the terms. On Claude Models on Google Cloud (Google managed), you might first need to [link a project](https://platform.claude.com/docs/en/manage-claude/user-profiles-verification-portal#link-an-aws-account-or-google-cloud-project) for **Customer use**. Ask which project to link and see [Keep ZDR off a Google Cloud project](https://platform.claude.com/docs/en/manage-claude/user-profiles/check-eligibility#keep-zdr-off-a-google-cloud-project).
* The portal offers to link your organization to another one. You can’t undo a link yourself.

## Check against the criteria

If Anthropic has approved your eligibility criteria in writing, apply them to each end customer. Otherwise, [get the list](https://platform.claude.com/docs/en/manage-claude/user-profiles/check-eligibility#download-the-list).

Record the criteria, the date, and the result for each end customer. When you [mark end customers who meet the criteria](https://platform.claude.com/docs/en/manage-claude/user-profiles/check-eligibility#mark-each-eligible-end-customer), set the type to `policy`. For end customers who don’t meet the criteria, also [check the list](https://platform.claude.com/docs/en/manage-claude/user-profiles/check-eligibility#download-the-list).

An end customer is eligible if they have a direct agreement with you and either appear on the list or meet criteria that Anthropic approved in writing. Don’t start serving anyone else with ZDR.
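
The following is a minimal sketch of this rule, assuming that you already track the three facts for each end customer. The `EligibilityCheck` record, its field names, and `attestation_type` are hypothetical. Only the `policy` and `list` type values come from this page.

```python
from dataclasses import dataclass
from typing import Optional


@dataclass(frozen=True)
class EligibilityCheck:
    """Hypothetical record of one check. The field names are assumptions."""

    has_direct_agreement: bool
    meets_approved_criteria: bool  # criteria that Anthropic approved in writing
    verified_on_list: bool  # matched against the list and confirmed


def attestation_type(check: EligibilityCheck) -> Optional[str]:
    """Return the type to mark the profile with, or None if not eligible."""
    # Without a direct agreement, neither route makes the customer eligible.
    if not check.has_direct_agreement:
        return None
    # Approved criteria are applied first, and the list covers the others.
    if check.meets_approved_criteria:
        return "policy"
    if check.verified_on_list:
        return "list"
    return None


print(attestation_type(EligibilityCheck(True, False, True)))  # list
```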

## Get the list

Anthropic publishes the list as a series of versions. Each version is one complete CSV file with its own ID, which starts with `elst_`. The list is confidential under your Agreement with Anthropic: use it only to check eligibility, and share it only with the people who need to see it within your organization to do that work.

[Download each version with the API](https://platform.claude.com/docs/en/manage-claude/user-profiles/check-eligibility#download-with-the-api). If you can’t use the API, your account team can send you the list as a file. Ask them for the version’s ID too.

### Download the list with the API

The list requests work only on the Claude API. On a cloud platform, send them from your organization on the Claude API.

Download the list once for each version, not once for each end customer.

Getting the list takes two requests. Both need the `platform-efs-attestation-2026-11-05` beta, which the SDK and the CLI send for you.

First, [find the newest version](https://platform.claude.com/docs/en/api/beta/user_profiles/eligibility_lists/list) of the list for the `efs_edc_20261119` policy:

<CodeGroup>
  <CodeGroupItem>
    The cURL samples on this page get an access token from [CLI sign-in](https://platform.claude.com/docs/en/cli-sdks-libraries/cli/authentication). A workload, such as a server, sends its [federation token](https://platform.claude.com/docs/en/manage-claude/workload-identity-federation#authenticate-from-your-workload) in the `Authorization` header instead.

    ```bash cURL
    curl "https://api.anthropic.com/v1/user_profiles/eligibility_lists?policy=efs_edc_20261119&limit=1" \
      -H "Authorization: Bearer $(ant auth print-credentials --access-token)" \
      -H "anthropic-version: 2026-10-21" \
      -H "anthropic-beta: platform-efs-attestation-2026-11-05"
    ```
  </CodeGroupItem>

  ```bash CLI
  ant beta:user-profiles:eligibility-lists list \
    --policy efs_edc_20261119 \
    --limit 1 \
    --max-items 1
  ```

  ```python Python
  import anthropic

  client = anthropic.Anthropic()

  page = client.beta.user_profiles.eligibility_lists.list(
      policy="efs_edc_20261119",
      limit=1,
  )

  for version in page.data:
      print(version.id, version.file.size_bytes, version.file.sha256)
  ```

  ```typescript TypeScript
  import Anthropic from "@anthropic-ai/sdk";

  const client = new Anthropic();

  const page = await client.beta.userProfiles.eligibilityLists.list({
    policy: "efs_edc_20261119",
    limit: 1
  });

  for (const version of page.data) {
    console.log(version.id, version.file.size_bytes, version.file.sha256);
  }
  ```

  ```csharp C#
  using Anthropic;

  AnthropicClient client = new();

  var page = await client.Beta.UserProfiles.EligibilityLists.List(
      new() { Policy = "efs_edc_20261119", Limit = 1 }
  );

  foreach (var version in page.Items)
  {
      Console.WriteLine($"{version.ID} {version.File.SizeBytes} {version.File.Sha256}");
  }
  ```

  ```go Go
  package main

  import (
  	"context"
  	"fmt"
  	"log"

  	"github.com/anthropics/anthropic-sdk-go/v2"
  )

  func main() {
  	client := anthropic.NewClient()

  	page, err := client.Beta.UserProfiles.EligibilityLists.List(
  		context.Background(),
  		anthropic.BetaUserProfileEligibilityListListParams{
  			Policy: "efs_edc_20261119",
  			Limit:  anthropic.Int(1),
  		},
  	)
  	if err != nil {
  		log.Fatal(err)
  	}

  	for _, version := range page.Data {
  		fmt.Println(version.ID, version.File.SizeBytes, version.File.Sha256)
  	}
  }
  ```

  ```java Java
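  import com.anthropic.client.AnthropicClient;
  import com.anthropic.client.okhttp.AnthropicOkHttpClient;
  import com.anthropic.models.beta.userprofiles.eligibilitylists.EligibilityListListParams;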

  void main() {
      AnthropicClient client = AnthropicOkHttpClient.fromEnv();

      var params = EligibilityListListParams.builder()
          .policy("efs_edc_20261119")
          .limit(1)
          .build();
      var page = client.beta().userProfiles().eligibilityLists().list(params);

      for (var version : page.data()) {
          IO.println(version.id() + " " + version.file().sizeBytes() + " " + version.file().sha256());
      }
  }
  ```

  ```php PHP
  use Anthropic\Client;

  $client = new Client();

  $page = $client->beta->userProfiles->eligibilityLists->list(
      policy: 'efs_edc_20261119',
      limit: 1,
  );

  foreach ($page->getItems() as $version) {
      echo "{$version->id} {$version->file->sizeBytes} {$version->file->sha256}\n";
  }
  ```

  ```ruby Ruby
  require "anthropic"

  client = Anthropic::Client.new

  page = client.beta.user_profiles.eligibility_lists.list(
    policy: "efs_edc_20261119",
    limit: 1
  )

  page.data.each do |version|
    puts "#{version.id} #{version.file.size_bytes} #{version.file.sha256}"
  end
  ```

  ```rust Rust
  let client = Client::from_env()?;

  let params = EligibilityListListParams::new("efs_edc_20261119").limit(1);
  let lists = client.beta().user_profiles().eligibility_lists();
  let page = lists.list(params).await?;

  for version in page.data {
      let file = version.file;
      println!("{} {} {}", version.id, file.size_bytes, file.sha256);
  }
  ```
</CodeGroup>

The response holds the newest version:

```json
{
  "data": [
    {
      "type": "eligibility_list",
      "id": "elst_011CZkZEw1jJdr7oATSiWoB2",
      "policy": "efs_edc_20261119",
      "file": {
        "size_bytes": 8012345,
        "sha256": "9f86d081884c7d659a2feaa0c55ad015a3bf4f1b2b0b822cd15d6c15b0f00a08"
      },
      "created_at": "2026-12-01T17:00:00Z"
    }
  ],
  "next_page": null
}
```

If this request returns a 404 error, check that you accepted the terms and that the credential belongs to the organization that serves your end customers. Access can take a few minutes to take effect. If the error continues, or if the `data` list is empty, ask your account team.

If your end customers [apply to Anthropic directly](https://platform.claude.com/docs/en/manage-claude/user-profiles/end-customer-applications), you don’t get the list, so the 404 error is expected.
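
Because you download the list only once for each version, you can compare the returned `id` with the last one you checked. This sketch works on the parsed JSON response. The `version_to_download` function and the stored `last_checked_id` value are hypothetical, and how you store that ID is up to you.

```python
from typing import Any, Dict, Optional


def version_to_download(
    response: Dict[str, Any], last_checked_id: Optional[str]
) -> Optional[Dict[str, Any]]:
    """Hypothetical helper: return the version to download, or None if you have it."""
    versions = response["data"]
    if not versions:
        raise LookupError("No list version returned. Ask your account team.")
    # With limit=1, the only item is the newest version.
    newest = versions[0]
    if newest["id"] == last_checked_id:
        return None
    return newest


response = {"data": [{"id": "elst_011CZkZEw1jJdr7oATSiWoB2"}], "next_page": None}
print(version_to_download(response, "elst_011CZkZEw1jJdr7oATSiWoB2"))  # None
```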

Then, [download that version’s file](https://platform.claude.com/docs/en/api/beta/user_profiles/eligibility_lists/download) with the `id` from the response:

<CodeGroup>
  ```bash cURL
  curl -fsS https://api.anthropic.com/v1/user_profiles/eligibility_lists/elst_011CZkZEw1jJdr7oATSiWoB2/content \
    -H "Authorization: Bearer $(ant auth print-credentials --access-token)" \
    -H "anthropic-version: 2026-10-21" \
    -H "anthropic-beta: platform-efs-attestation-2026-11-05" \
    -o eligibility_list.csv
  ```

  ```bash CLI
  ant beta:user-profiles:eligibility-lists download \
    --eligibility-list-id elst_011CZkZEw1jJdr7oATSiWoB2 \
    --output eligibility_list.csv
  ```

  ```python Python
  import anthropic

  client = anthropic.Anthropic()

  file = client.beta.user_profiles.eligibility_lists.download(
      "elst_011CZkZEw1jJdr7oATSiWoB2"
  )

  file.write_to_file("eligibility_list.csv")
  ```

  ```typescript TypeScript
  import { writeFile } from "node:fs/promises";
  import Anthropic from "@anthropic-ai/sdk";

  const client = new Anthropic();

  const file = await client.beta.userProfiles.eligibilityLists.download(
    "elst_011CZkZEw1jJdr7oATSiWoB2"
  );

  await writeFile("eligibility_list.csv", file.body!);
  ```

  ```csharp C#
  using Anthropic;

  AnthropicClient client = new();

  using var file = await client.Beta.UserProfiles.EligibilityLists.Download(
      "elst_011CZkZEw1jJdr7oATSiWoB2"
  );

  await using var source = await file.ReadAsStream();
  await using var destination = File.Create("eligibility_list.csv");
  await source.CopyToAsync(destination);
  ```

  ```go Go
  package main

  import (
  	"context"
  	"io"
  	"log"
  	"os"

  	"github.com/anthropics/anthropic-sdk-go/v2"
  )

  func main() {
  	client := anthropic.NewClient()

  	resp, err := client.Beta.UserProfiles.EligibilityLists.Download(
  		context.Background(),
  		"elst_011CZkZEw1jJdr7oATSiWoB2",
  		anthropic.BetaUserProfileEligibilityListDownloadParams{},
  	)
  	if err != nil {
  		log.Fatal(err)
  	}
  	defer resp.Body.Close()

  	out, err := os.Create("eligibility_list.csv")
  	if err != nil {
  		log.Fatal(err)
  	}
  	defer out.Close()

  	if _, err := io.Copy(out, resp.Body); err != nil {
  		log.Fatal(err)
  	}
  }
  ```

  ```java Java
  import com.anthropic.client.AnthropicClient;
  import com.anthropic.client.okhttp.AnthropicOkHttpClient;

  void main() throws IOException {
      AnthropicClient client = AnthropicOkHttpClient.fromEnv();

      try (var response = client.beta().userProfiles().eligibilityLists()
              .download("elst_011CZkZEw1jJdr7oATSiWoB2");
          var body = response.body()) {
          Files.copy(body, Path.of("eligibility_list.csv"), StandardCopyOption.REPLACE_EXISTING);
      }
  }
  ```

  ```php PHP
  use Anthropic\Client;

  $client = new Client();

  $file = $client->beta->userProfiles->eligibilityLists->download(
      eligibilityListID: 'elst_011CZkZEw1jJdr7oATSiWoB2',
  );

  file_put_contents('eligibility_list.csv', $file);
  ```

  ```ruby Ruby
  require "anthropic"

  client = Anthropic::Client.new

  file = client.beta.user_profiles.eligibility_lists.download("elst_011CZkZEw1jJdr7oATSiWoB2")

  IO.copy_stream(file, "eligibility_list.csv")
  ```

  ```rust Rust
  let client = Client::from_env()?;

  let lists = client.beta().user_profiles().eligibility_lists();
  let file = lists.download("elst_011CZkZEw1jJdr7oATSiWoB2").await?;

  file.save_to("eligibility_list.csv").await?;
  ```
</CodeGroup>

Before you use the file, check that its size and SHA-256 hash match `size_bytes` and `sha256`. If either value differs, download the whole file again.
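
One way to run this check uses only the Python standard library. This is a minimal sketch: the `file_matches` name and the 1 MiB read size are assumptions, and it assumes that `sha256` is a hexadecimal string, as in the sample response.

```python
import hashlib
from pathlib import Path


def file_matches(path: Path, size_bytes: int, sha256: str) -> bool:
    """Hypothetical helper: True if the file has the expected size and hash."""
    # The size check is cheap and catches truncated downloads first.
    if path.stat().st_size != size_bytes:
        return False
    digest = hashlib.sha256()
    with path.open("rb") as f:
        # Read in 1 MiB chunks (an arbitrary size) to keep memory use low.
        for chunk in iter(lambda: f.read(1024 * 1024), b""):
            digest.update(chunk)
    return digest.hexdigest() == sha256.lower()
```

Call it with `Path("eligibility_list.csv")` and the two values from the version’s `file` object. Reading in binary mode matters, because text mode can change line endings and therefore the hash.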

If the download returns a 404 error, find the newest version again and use its ID. Your organization can send up to five download requests a minute. Beyond that, the request returns a 429 error, so wait 60 seconds before you try again.

On either request, a 403 error means that the credential lacks the [role that these requests need](https://platform.claude.com/docs/en/manage-claude/user-profiles/check-eligibility#before-you-begin). After a 503 error, try again.
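
The error handling for the download request can be sketched as a small decision function. The action names and `next_step` are hypothetical, and the 5-second wait after a 503 error is an assumption. Only the 60-second wait after a 429 error comes from this page.

```python
from enum import Enum
from typing import Tuple


class Action(Enum):
    """Hypothetical names for what to do after a download attempt."""

    VERIFY_FILE = "check size_bytes and sha256"
    FIND_NEWEST = "find the newest version and use its ID"
    RETRY = "wait, then send the same request"
    FIX_CREDENTIAL = "use a credential with the required role"
    STOP = "unexpected status"


def next_step(status: int) -> Tuple[Action, int]:
    """Return the action and the seconds to wait before taking it."""
    if status == 200:
        return Action.VERIFY_FILE, 0
    if status == 404:
        return Action.FIND_NEWEST, 0
    if status == 429:
        return Action.RETRY, 60
    if status == 503:
        return Action.RETRY, 5  # assumption: choose a delay that suits you
    if status == 403:
        return Action.FIX_CREDENTIAL, 0  # retrying can't add a missing role
    return Action.STOP, 0
```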

## Match your end customers

The file has a header row and two columns: `legal_name` and `domains`. Semicolons separate a company’s domains, and some companies have none.
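
A minimal sketch of a reader for this format follows. The `read_list` function and the sample rows are hypothetical, and lowercasing domains is a choice made here so that later comparisons ignore case.

```python
import csv
import io
from typing import FrozenSet, Iterable, List, Tuple


def read_list(lines: Iterable[str]) -> List[Tuple[str, FrozenSet[str]]]:
    """Hypothetical helper: return (legal name, domains) for each row."""
    entries = []
    for row in csv.DictReader(lines):
        # An empty or missing cell produces an empty set of domains.
        parts = (row["domains"] or "").split(";")
        domains = frozenset(p.strip().lower() for p in parts if p.strip())
        entries.append((row["legal_name"].strip(), domains))
    return entries


# Made-up rows, not data from the real list.
sample = io.StringIO(
    "legal_name,domains\n"
    '"Example, Inc.",example.com;Example.org\n'
    "Sample Agency,\n"
)
entries = read_list(sample)
print(len(entries))  # 2
```

A CSV parser is safer than splitting on commas, because a legal name can contain a comma. To read the downloaded file, pass a file object opened with `newline=""`.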

Compare the domain and legal name of each end customer with the list on your own systems. You can use your own tools or the matching script from your account team. You don’t send Anthropic the names of your end customers for this check.

| Result | Eligibility |
| ----- | ----- |
| The domain matches. | Eligible if the legal name on the list is the company that has the agreement with you. Otherwise, not eligible through the list. |
| Only the legal name matches. | Eligible after you verify that it’s the company that has the agreement with you. |
| Nothing matches. | Not eligible through the list. |

When you match end customers against the list, follow these rules:

* Use the company’s primary domain. Ignore personal email domains, such as `gmail.com`.
* Check each legal entity separately, including subsidiaries and government agencies. A match on a parent doesn’t cover related entities unless Anthropic confirms it in writing.
* Record the list version’s ID, the date, and the result for each end customer. You need the ID to [mark each eligible end customer](https://platform.claude.com/docs/en/manage-claude/user-profiles/check-eligibility#mark-each-eligible-end-customer).
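
The table and rules can be sketched as a function that finds candidate rows and returns a record to keep. It isn’t the matching script from your account team. The function names, the record fields, the name normalization, and every personal domain except `gmail.com` are assumptions.

```python
from datetime import date
from typing import Any, Dict, FrozenSet, List, Tuple

# Assumption: extend this set with the personal email domains you see.
PERSONAL_DOMAINS = {"gmail.com", "outlook.com", "yahoo.com"}


def normalize(name: str) -> str:
    """Ignore case and repeated whitespace, and nothing else."""
    return " ".join(name.casefold().split())


def match(
    legal_name: str,
    domain: str,
    entries: List[Tuple[str, FrozenSet[str]]],
    list_id: str,
    checked_on: date,
) -> Dict[str, Any]:
    """Hypothetical matcher: report which kind of match was found."""
    domain = domain.strip().lower()
    result, candidates = "none", []

    if domain and domain not in PERSONAL_DOMAINS:
        # Exact comparison only, so a subdomain doesn't match its parent.
        candidates = [
            name for name, domains in entries if domain in {d.lower() for d in domains}
        ]
        if candidates:
            result = "domain"

    if not candidates:
        wanted = normalize(legal_name)
        candidates = [name for name, _ in entries if normalize(name) == wanted]
        if candidates:
            result = "legal_name"

    return {
        "list_id": list_id,
        "checked_on": checked_on.isoformat(),
        "result": result,
        "candidates": candidates,  # names to verify against your agreement
    }


# Made-up rows, not data from the real list.
entries = [("Example, Inc.", frozenset({"example.com"})), ("Sample Agency", frozenset())]
record = match("Example Subsidiary LLC", "example.com", entries, "elst_example", date(2026, 12, 2))
print(record["result"], record["candidates"])  # domain ['Example, Inc.']
```

The function returns candidates instead of a yes or no, because both kinds of match still require you to confirm the legal entity. In the example, the domain matches, but the name on the list is a different company from the one being checked.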

A match alone doesn’t turn on ZDR. To offer ZDR to an end customer, you also [mark them as eligible](https://platform.claude.com/docs/en/manage-claude/user-profiles/check-eligibility#mark-each-eligible-end-customer) and [separate their traffic](https://platform.claude.com/docs/en/manage-claude/user-profiles/check-eligibility#separate-eligible-traffic). End customers don’t have to do anything.

For end customers who don’t match, [apply any criteria that Anthropic approved in writing](https://platform.claude.com/docs/en/manage-claude/user-profiles/check-eligibility#if-you-check-without-the-list). The list changes, so check them again [when there’s a new version](https://platform.claude.com/docs/en/manage-claude/user-profiles/check-eligibility#when-theres-a-new-version).

## Separate eligible traffic

For the models that your terms cover, split traffic into two groups:

* Send requests for **eligible end customers** through a [workspace](https://platform.claude.com/docs/en/manage-claude/workspaces) with ZDR.
* Send requests for **end customers who aren’t eligible** through a separate workspace with [30-day retention](https://platform.claude.com/docs/en/manage-claude/api-and-data-retention#enable-30-day-retention-for-a-workspace).

If an eligible end customer serves Claude to their own customers, only their internal use can get ZDR. Send their other requests through the workspace with 30-day retention.

How you separate the groups depends on the platform:

* **The Claude API, Claude Platform on AWS, and Claude Models on Google Cloud (Anthropic managed):** Use a separate workspace for each group.
* **Amazon Bedrock:** Use a separate AWS account for each group, and send your Anthropic account team each group’s account IDs.
* **Claude Models on Google Cloud (Google managed):** Use a separate Google Cloud project for each group, and send your Anthropic account team each group’s project numbers, saying which group each one serves.
* **Microsoft Foundry:** Use a separate Azure subscription for each group, with eligible end customers in one that [has Legacy ZDR](https://platform.claude.com/docs/en/manage-claude/microsoft-foundry-data-handling#legacy-zero-data-retention). Send your Anthropic account team each group’s subscription IDs.

Keep your own usage in a third workspace, account, project, or subscription. If you plan to adopt [Enterprise Frontier Safeguards](https://platform.claude.com/docs/en/manage-claude/enterprise-frontier-safeguards/overview), use a [separate organization](https://support.claude.com/en/articles/9796807-create-and-manage-workspaces-in-the-claude-console#h_816b6c2559) for your own usage instead, so you move your traffic only once. Plan that organization’s setup with your account team before you create it, because a new organization might start without Legacy ZDR.
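
The grouping rules can be sketched as one routing decision for each request. The group names, the parameters, and the set of eligible customer IDs are hypothetical. You would map each group to a workspace, account, project, or subscription on your platform.

```python
from enum import Enum
from typing import AbstractSet, Optional


class Group(Enum):
    """Hypothetical labels for the three destinations."""

    ZDR = "eligible end customers"
    RETENTION_30_DAY = "standard retention"
    OWN_USAGE = "your own usage"


def choose_group(
    customer_id: Optional[str],  # None means the request is your own usage
    for_their_customers: bool,  # True if this request is for their own customers
    eligible_ids: AbstractSet[str],
) -> Group:
    if customer_id is None:
        return Group.OWN_USAGE
    # Only an eligible end customer's internal use can get ZDR.
    if customer_id in eligible_ids and not for_their_customers:
        return Group.ZDR
    # Unknown or unchecked customers fall through to standard retention.
    return Group.RETENTION_30_DAY


print(choose_group("customer-a", True, {"customer-a"}).name)  # RETENTION_30_DAY
```

Making standard retention the default means that a missing eligibility result can’t send a request to the ZDR group.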

If you have [Legacy ZDR](https://platform.claude.com/docs/en/manage-claude/api-and-data-retention#zero-data-retention-zdr-scope), accepting the terms in the Verification Portal lets your workspaces use the models that your terms cover with ZDR.

<Warning>
  When access is on, it covers every workspace without 30-day retention in the organization that serves your end customers, including the Default Workspace. So set up the workspace for end customers who aren’t eligible before you send their requests to these models.
</Warning>

On any cloud platform, contact your Anthropic account team before you accept the terms, because they might need to set up access first. Until they confirm that ZDR is on there, don’t rely on it or move eligible traffic to that platform.

On Amazon Bedrock, Claude Models on Google Cloud (Google managed), and Microsoft Foundry, ZDR can cover the whole account, project, or subscription. It can turn on at any time after you accept the terms. If end customers who aren’t eligible already use these models there, move their traffic before you accept. If you already accepted, move it right away. For a model with a later date from Anthropic, you can move that model’s traffic by that date instead. On Amazon Bedrock, you might also have to opt in at AWS after you accept (see [Set up ZDR for your end customers](https://platform.claude.com/docs/en/manage-claude/user-profiles/offer-zero-data-retention?cloud=aws_bedrock#set-up-zdr)).

### Keep ZDR off a Google Cloud project

On Claude Models on Google Cloud (Google managed), ZDR can cover every project that’s linked to your company, including projects that you or Anthropic link after you accept the terms. ZDR might also reach models that your terms don’t cover, and a project’s data retention setting in Google Cloud might not prevent it. You can’t undo ZDR there, and your account team might not be able to either.

For this reason, use a new project for requests that shouldn’t get ZDR, such as requests from end customers who aren’t eligible to the models that your terms cover. Set up the project to meet the [30-day data retention requirement](https://platform.claude.com/docs/en/manage-claude/api-and-data-retention#model-specific-data-retention-requirements) of the models that it uses. Ask your Anthropic account team to keep ZDR off that project, and don’t [link it in the Verification Portal](https://platform.claude.com/docs/en/manage-claude/user-profiles-verification-portal#link-an-aws-account-or-google-cloud-project) until they confirm.

Before you accept the terms, you can instead ask your account team to keep ZDR off a linked project that these requests use. The whole project then has to meet the same retention requirement. Wait for their confirmation before you accept.

### Set up the workspaces

To set up the workspaces on the Claude API, Claude Platform on AWS, and Claude Models on Google Cloud (Anthropic managed), follow these steps:

<Steps>
  <Step title="Create the workspaces">
    Have an organization admin [create a workspace](https://platform.claude.com/docs/en/manage-claude/workspaces#create-a-workspace) for each group of traffic. Don’t use the Default Workspace for either group. On the Claude API, every user whose organization role allows API access can use the Default Workspace.

    A new workspace doesn’t copy other workspaces’ settings. Before you use it, check its [spend and rate limits](https://platform.claude.com/docs/en/manage-claude/workspaces#setting-workspace-limits) and, if you use US-only inference, its [data residency settings](https://platform.claude.com/docs/en/manage-claude/data-residency#workspace-level-restrictions). If you signed ZDR terms outside the portal, ask your account team before you send traffic through a new workspace.
  </Step>

  <Step title="Turn on 30-day retention">
    <Warning>
      If your [Business Associate Agreement (BAA)](https://support.claude.com/en/articles/15455031) covers protected health information (PHI) only when you use ZDR, don’t send PHI through a workspace with 30-day retention.
    </Warning>

    Have an organization admin [turn on 30-day retention](https://platform.claude.com/docs/en/manage-claude/api-and-data-retention#enable-30-day-retention-for-a-workspace) for the workspace for end customers who aren’t eligible.

    To use PHI with a model that [requires 30-day retention](https://platform.claude.com/docs/en/manage-claude/api-and-data-retention#model-specific-data-retention-requirements), ask your account team about a separate [HIPAA-ready organization](https://platform.claude.com/docs/en/manage-claude/api-and-data-retention#hipaa-readiness). Don’t send PHI until they confirm it’s ready.
  </Step>

  <Step title="Set up workloads">
    On the Claude API, give your workloads a credential for each workspace they use, such as a [service account’s federated token](https://platform.claude.com/docs/en/manage-claude/workload-identity-federation#service-accounts). On Claude Models on Google Cloud (Anthropic managed) and Claude Platform on AWS, [each request names its workspace](https://platform.claude.com/docs/en/manage-claude/workspaces#access-on-cloud-platforms) instead.

    If a workload serves more than one group, have it choose each request’s workspace from your eligibility results. A workload that changes workspaces can’t reach some resources from its old one, so check [which resources are scoped to a workspace](https://platform.claude.com/docs/en/manage-claude/workspaces#api-keys-and-resource-scoping).
  </Step>

  <Step title="Test each workspace">
    On the Claude API, send one request through each workspace. Until access is on, use a model that doesn’t [require data retention](https://platform.claude.com/docs/en/manage-claude/api-and-data-retention#model-specific-data-retention-requirements). Check that the [`anthropic-workspace-id` response header](https://platform.claude.com/docs/en/manage-claude/workspaces#identify-the-workspace-behind-an-api-response) matches the workspace’s ID.
  </Step>
</Steps>
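
The header comparison in the last step can be sketched as follows, assuming that you can read the response headers as a mapping. The `served_by_workspace` function and the workspace IDs are hypothetical placeholders.

```python
from typing import Mapping


def served_by_workspace(headers: Mapping[str, str], expected_id: str) -> bool:
    """Hypothetical helper: True if the response names the expected workspace."""
    # HTTP header names are case-insensitive, so compare them in lowercase.
    lowered = {name.lower(): value for name, value in headers.items()}
    # A missing header counts as a failure.
    return lowered.get("anthropic-workspace-id") == expected_id


# Placeholder IDs: use the IDs of your own workspaces.
headers = {"Anthropic-Workspace-Id": "workspace-for-eligible"}
print(served_by_workspace(headers, "workspace-for-others"))  # False
```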

### Check that access is on

Before you move eligible traffic, check your setup. On Amazon Bedrock, Claude Models on Google Cloud (Google managed), and Microsoft Foundry, your Anthropic account team confirms that access is on. On the other platforms, confirm the retention settings and send a test request:

<Steps>
  <Step title="Confirm the retention settings">
    Have an organization admin open the [Data retention](https://platform.claude.com/data-controls/retention) page in the Claude Console. If the page has a dropdown menu at the top, select each workspace there.

    Confirm that the workspace for end customers who aren’t eligible has standard (30-day) data retention and that the one for eligible end customers doesn’t. A wrong setting doesn’t return an error.
  </Step>

  <Step title="Send a test request">
    Send one request through the workspace for eligible end customers to a model that your terms cover. Until access is on, the request returns a 404 error or the 400 error described in [Model-specific data retention requirements](https://platform.claude.com/docs/en/manage-claude/api-and-data-retention#model-specific-data-retention-requirements). Don’t turn on 30-day retention in that workspace to clear the error.
  </Step>
</Steps>

If the error continues or that workspace has standard data retention, contact your account team.

When access is on, [mark eligible end customers](https://platform.claude.com/docs/en/manage-claude/user-profiles/check-eligibility#mark-each-eligible-end-customer) and then move their traffic to the workspace with ZDR. Don’t tell end customers that ZDR applies until access is on and you’ve recorded that they’re eligible, marked them, and moved their traffic.
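
If your product shows end customers their retention status, you could gate that message on these four conditions. This is a minimal sketch, and the step names and functions are hypothetical.

```python
from typing import AbstractSet, List

# Hypothetical names for the four conditions.
REQUIRED_STEPS = (
    "access_on",
    "eligibility_recorded",
    "profile_marked",
    "traffic_moved",
)


def missing_steps(done: AbstractSet[str]) -> List[str]:
    """Return the conditions that aren't met yet, in the order listed."""
    return [step for step in REQUIRED_STEPS if step not in done]


def can_announce_zdr(done: AbstractSet[str]) -> bool:
    """True only when every condition is met for this end customer."""
    return not missing_steps(done)


print(missing_steps({"access_on", "eligibility_recorded"}))
# ['profile_marked', 'traffic_moved']
```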

## Mark each eligible end customer

To offer ZDR to an end customer, mark them as eligible on their user profile. A mark covers only the end customer you checked, so don’t reuse their user profile for anyone else.

By marking end customers, you tell Anthropic that you established their eligibility as your terms require. If your terms require records, you also tell Anthropic that you hold them, and Anthropic might audit them.

[Update the user profile](https://platform.claude.com/docs/en/api/beta/user_profiles/update) with `POST /v1/user_profiles/{id}`. In `policy_attestations`, set `efs_edc_20261119` to `{"type": "list", "eligibility_list_id": "elst_..."}`, with the ID of the version you matched against. Other keys in `policy_attestations` stay as they are.

For an end customer who meets criteria that Anthropic approved in writing, set `efs_edc_20261119` to `{"type": "policy"}` instead.
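
If one workload marks end customers through both routes, a small helper can build either request body. This sketch only builds the JSON and doesn’t send it. The `attestation_body` function and its `elst_` prefix check are assumptions added for illustration.

```python
import json
from typing import Any, Dict, Optional

POLICY = "efs_edc_20261119"


def attestation_body(list_id: Optional[str] = None) -> Dict[str, Any]:
    """Hypothetical helper: pass a list ID for a list match, or nothing for policy."""
    if list_id is None:
        # Met criteria that Anthropic approved in writing.
        attestation = {"type": "policy"}
    elif list_id.startswith("elst_"):
        # Use the ID of the version that you matched against.
        attestation = {"type": "list", "eligibility_list_id": list_id}
    else:
        raise ValueError("A list version ID starts with elst_")
    return {"policy_attestations": {POLICY: attestation}}


print(json.dumps(attestation_body()))
# {"policy_attestations": {"efs_edc_20261119": {"type": "policy"}}}
```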

In the sample, replace both IDs with your own. In the `anthropic-beta` header, send the `platform-efs-attestation-2026-11-05` beta and no beta whose name starts with `user-profiles-`. In the SDK and the CLI, call the beta method and pass the beta yourself:

<CodeGroup>
  ```bash cURL
  curl https://api.anthropic.com/v1/user_profiles/uprof_011CZkZCu8hGbp5mYRQgUmz9 \
    -H "Authorization: Bearer $(ant auth print-credentials --access-token)" \
    -H "anthropic-version: 2026-10-21" \
    -H "anthropic-beta: platform-efs-attestation-2026-11-05" \
    -H "content-type: application/json" \
    -d '{
      "policy_attestations": {
        "efs_edc_20261119": {
          "type": "list",
          "eligibility_list_id": "elst_011CZkZEw1jJdr7oATSiWoB2"
        }
      }
    }'
  ```

  ```bash CLI
  ant beta:user-profiles update \
    --user-profile-id uprof_011CZkZCu8hGbp5mYRQgUmz9 \
    --beta platform-efs-attestation-2026-11-05 <<YAML
  policy_attestations:
    efs_edc_20261119:
      type: list
      eligibility_list_id: elst_011CZkZEw1jJdr7oATSiWoB2
  YAML
  ```

  ```python Python
  import anthropic

  client = anthropic.Anthropic()

  profile = client.beta.user_profiles.update(
      "uprof_011CZkZCu8hGbp5mYRQgUmz9",
      policy_attestations={
          "efs_edc_20261119": {
              "type": "list",
              "eligibility_list_id": "elst_011CZkZEw1jJdr7oATSiWoB2",
          },
      },
      betas=["platform-efs-attestation-2026-11-05"],
  )

  print(profile.policy_attestations)
  ```

  ```typescript TypeScript
  import Anthropic from "@anthropic-ai/sdk";

  const client = new Anthropic();

  const profile = await client.beta.userProfiles.update("uprof_011CZkZCu8hGbp5mYRQgUmz9", {
    policy_attestations: {
      efs_edc_20261119: {
        type: "list",
        eligibility_list_id: "elst_011CZkZEw1jJdr7oATSiWoB2"
      }
    },
    betas: ["platform-efs-attestation-2026-11-05"]
  });

  console.log(profile.policy_attestations);
  ```

  ```csharp C#
  using Anthropic;
  using Anthropic.Models.Beta.UserProfiles;

  AnthropicClient client = new();

  var profile = await client.Beta.UserProfiles.Update(
      "uprof_011CZkZCu8hGbp5mYRQgUmz9",
      new()
      {
          PolicyAttestations = new Dictionary<string, BetaUserProfilePolicyAttestationParams?>
          {
              ["efs_edc_20261119"] = new BetaUserProfilePolicyAttestationListMatch(
                  "elst_011CZkZEw1jJdr7oATSiWoB2"
              ),
          },
          Betas = ["platform-efs-attestation-2026-11-05"],
      }
  );

  Console.WriteLine(profile.PolicyAttestations["efs_edc_20261119"]);
  ```

  ```go Go
  package main

  import (
  	"context"
  	"fmt"
  	"log"

  	"github.com/anthropics/anthropic-sdk-go/v2"
  )

  func main() {
  	client := anthropic.NewClient()

  	profile, err := client.Beta.UserProfiles.Update(
  		context.Background(),
  		"uprof_011CZkZCu8hGbp5mYRQgUmz9",
  		anthropic.BetaUserProfileUpdateParams{
  			PolicyAttestations: map[string]anthropic.BetaUserProfilePolicyAttestationParamsUnion{
  				"efs_edc_20261119": anthropic.BetaUserProfilePolicyAttestationParamsOfList(
  					"elst_011CZkZEw1jJdr7oATSiWoB2",
  				),
  			},
  			Betas: []anthropic.AnthropicBeta{"platform-efs-attestation-2026-11-05"},
  		},
  	)
  	if err != nil {
  		log.Fatal(err)
  	}

  	fmt.Println(profile.PolicyAttestations["efs_edc_20261119"].RawJSON())
  }
  ```

  ```java Java
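  import com.anthropic.client.AnthropicClient;
  import com.anthropic.client.okhttp.AnthropicOkHttpClient;
  import com.anthropic.core.JsonValue;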
  import com.anthropic.models.beta.userprofiles.UserProfileUpdateParams;

  void main() {
      AnthropicClient client = AnthropicOkHttpClient.fromEnv();

      var attestations = UserProfileUpdateParams.PolicyAttestations.builder()
          .putAdditionalProperty("efs_edc_20261119", JsonValue.from(Map.of(
              "type", "list",
              "eligibility_list_id", "elst_011CZkZEw1jJdr7oATSiWoB2")))
          .build();
      var params = UserProfileUpdateParams.builder()
          .policyAttestations(attestations)
          .addBeta("platform-efs-attestation-2026-11-05")
          .build();
      var profile = client.beta().userProfiles().update("uprof_011CZkZCu8hGbp5mYRQgUmz9", params);

      IO.println(profile.policyAttestations());
  }
  ```

  ```php PHP
  <?php

  require_once __DIR__ . '/vendor/autoload.php';

  use Anthropic\Beta\UserProfiles\BetaUserProfilePolicyAttestationListMatch;
  use Anthropic\Client;

  $client = new Client();

  $profile = $client->beta->userProfiles->update(
      userProfileID: 'uprof_011CZkZCu8hGbp5mYRQgUmz9',
      policyAttestations: [
          'efs_edc_20261119' => BetaUserProfilePolicyAttestationListMatch::with(
              eligibilityListID: 'elst_011CZkZEw1jJdr7oATSiWoB2',
          ),
      ],
      betas: ['platform-efs-attestation-2026-11-05'],
  );

  echo json_encode($profile->policyAttestations, JSON_PRETTY_PRINT), PHP_EOL;
  ```

  ```ruby Ruby
  require "anthropic"

  client = Anthropic::Client.new

  profile = client.beta.user_profiles.update(
    "uprof_011CZkZCu8hGbp5mYRQgUmz9",
    policy_attestations: {
      efs_edc_20261119: {
        type: :list,
        eligibility_list_id: "elst_011CZkZEw1jJdr7oATSiWoB2"
      }
    },
    betas: ["platform-efs-attestation-2026-11-05"]
  )

  puts profile.policy_attestations
  ```

  ```rust Rust
  use anthropic::{
      Client,
      types::beta::{
          AnthropicBeta,
          user_profiles::{BetaUserProfilePolicyAttestationParams, UserProfileUpdateParams},
      },
  };

  #[tokio::main]
  async fn main() -> anthropic::Result<()> {
      let client = Client::from_env()?;

      let attestation = BetaUserProfilePolicyAttestationParams::list("elst_011CZkZEw1jJdr7oATSiWoB2");
      let params = UserProfileUpdateParams::new("uprof_011CZkZCu8hGbp5mYRQgUmz9")
          .policy_attestations([("efs_edc_20261119", attestation)])
          .add_beta(AnthropicBeta::PlatformEfsAttestation2026_11_05);
      let profile = client.beta().user_profiles().update(params).await?;

      println!("{:#?}", profile.policy_attestations);
      Ok(())
  }
  ```
</CodeGroup>

The response shows the mark in `policy_attestations`. To read it later, retrieve the user profile with the same beta header.
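
The following minimal sketch shows one way to read a mark back. A `GET` on the same path as the update returns the user profile. The helper names `build_retrieve_request` and `read_mark` are hypothetical.

```python
import urllib.request
from typing import Optional

BETA = "platform-efs-attestation-2026-11-05"
POLICY_KEY = "efs_edc_20261119"


def build_retrieve_request(profile_id: str, access_token: str) -> urllib.request.Request:
    """Hypothetical helper: build, but don't send, the request that reads a profile."""
    # A GET on the update path returns the user profile.
    return urllib.request.Request(
        f"https://api.anthropic.com/v1/user_profiles/{profile_id}",
        headers={
            "Authorization": f"Bearer {access_token}",
            "anthropic-version": "2026-10-21",
            "anthropic-beta": BETA,  # The same beta header as the update.
        },
        method="GET",
    )


def read_mark(profile: dict) -> Optional[dict]:
    """Hypothetical helper: return the mark, or None if there isn't one."""
    attestations = profile.get("policy_attestations") or {}
    return attestations.get(POLICY_KEY)
```

You can pass the request to `urllib.request.urlopen`, parse the JSON body, and give the result to `read_mark`.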

Then, [send the user profile’s ID](https://platform.claude.com/docs/en/manage-claude/user-profiles/attribute-requests#attribute-each-request) on each request for this end customer.

If the update fails, check the HTTP status code:

| Status | What it means |
| ----- | ----- |
| `400` | The beta header is missing. |
| `400` | The `elst_` ID isn’t a published version, or it’s a [retired version](https://platform.claude.com/docs/en/manage-claude/user-profiles/check-eligibility#when-theres-a-new-version). |
| `400` | Your organization doesn’t have access to the list. |
| `400` | You sent the `policy` value, but your organization has to name a list version. |
| `403` | The credential lacks the [role it needs](https://platform.claude.com/docs/en/manage-claude/user-profiles/attribute-requests#which-role-a-credential-needs). |
| `403` | Your organization can’t mark end customers. Check the same things as for a [404 error on the list](https://platform.claude.com/docs/en/manage-claude/user-profiles/check-eligibility#download-with-the-api). |
| `503` | Anthropic couldn’t check your access. Try again. |
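
Of these errors, only `503` calls for sending the same request again. The following sketch retries on `503` and stops on anything else. The `send` callback, which stands in for your update call and returns its status code, is hypothetical. The attempt count and exponential backoff are assumptions, not values Anthropic specifies.

```python
import time
from typing import Callable


class UpdateFailed(Exception):
    """Hypothetical error type that carries the final status code."""

    def __init__(self, status: int) -> None:
        super().__init__(f"Update failed with status {status}")
        self.status = status


def update_with_retry(
    send: Callable[[], int],  # Hypothetical: sends the update and returns the status code.
    attempts: int = 3,  # Assumption: adjust for your system. Must be at least 1.
    base_delay: float = 1.0,  # Assumption: seconds before the first retry.
    sleep: Callable[[float], None] = time.sleep,
) -> int:
    for attempt in range(attempts):
        status = send()
        if 200 <= status < 300:
            return status
        if status != 503:
            # A 400 or 403 needs a fix to the request, credential, or access.
            raise UpdateFailed(status)
        if attempt < attempts - 1:
            sleep(base_delay * 2**attempt)  # Double the wait after each 503.
    raise UpdateFailed(503)
```

Because several causes share `400` and `403`, the status code alone doesn’t identify the fix, so it can help to log the response body as well.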

## Rules and special cases

### If you don’t have Legacy ZDR

To see whether you have Legacy ZDR, check a new workspace’s setting on the [Data retention](https://platform.claude.com/data-controls/retention) page. Without Legacy ZDR, your workspaces have standard data retention, and accepting the terms doesn’t change that on its own. Ask your account team about getting Legacy ZDR before you separate traffic.

### If your organizations are linked

If your organizations are linked in the portal, accept the terms once, in an organization that’s on the Claude API. That acceptance covers every linked organization that isn’t [HIPAA-ready](https://platform.claude.com/docs/en/manage-claude/api-and-data-retention#hipaa-readiness) and is set to [**Customer use**](https://platform.claude.com/docs/en/manage-claude/enterprise-frontier-safeguards/setup-console#accept-the-terms-steps). For an organization on a cloud platform, ask your account team to check that setting.

The person who accepts must be an admin of each linked organization, except those on Claude Platform on AWS, Claude Models on Google Cloud (Anthropic managed), or Microsoft Foundry.
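
These two rules can be sketched as checks over your own record of linked organizations. The `Organization` type, its fields, and both function names are hypothetical, and the sketch assumes you fill in the values yourself.

```python
from dataclasses import dataclass

# Platforms where the person who accepts doesn't have to be an admin.
ADMIN_EXEMPT_PLATFORMS = {
    "Claude Platform on AWS",
    "Claude Models on Google Cloud (Anthropic managed)",
    "Microsoft Foundry",
}


@dataclass
class Organization:
    """Hypothetical record of one linked organization."""

    name: str
    platform: str
    hipaa_ready: bool
    customer_use: bool  # True if the organization is set to Customer use.


def covered_by_acceptance(orgs: list[Organization]) -> list[str]:
    """Return the organizations that a single acceptance covers."""
    return [org.name for org in orgs if org.customer_use and not org.hipaa_ready]


def admin_required_in(orgs: list[Organization]) -> list[str]:
    """Return the organizations where the person who accepts must be an admin."""
    return [org.name for org in orgs if org.platform not in ADMIN_EXEMPT_PLATFORMS]
```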

### If your end users can’t direct or prompt the model

End users are the people outside your company who use your product or service. If they can’t direct or prompt the model, [classify each offering](https://platform.claude.com/docs/en/manage-claude/user-profiles/promptable-offerings#classify-an-offering) in your product. If your account team confirms that you have only non-promptable offerings, you don’t need the Platform Zero Data Retention terms for those offerings. Also, ask your account team how this check applies, how to separate traffic, and how many user profiles you need.

### When there’s a new version

Anthropic can add companies to the list or remove them, and each change creates a new version. To check for a new version, repeat the first request in [Download the list with the API](https://platform.claude.com/docs/en/manage-claude/user-profiles/check-eligibility#download-with-the-api). Then, compare the returned ID with the ID of the version you have. If the IDs differ, download the new file and use it for end customers you haven’t marked yet.
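
A minimal sketch of that refresh follows. The `fetch_latest_id` and `download` callbacks are hypothetical stand-ins for the API requests. Representing the list as a set of names and matching by exact name are simplifications, so use your own matching logic instead.

```python
from typing import Callable


def refresh_list(
    held_id: str,
    held_entries: set[str],
    fetch_latest_id: Callable[[], str],  # Hypothetical: returns the newest elst_ ID.
    download: Callable[[str], set[str]],  # Hypothetical: returns that version's entries.
) -> tuple[str, set[str]]:
    """Download the list only when the version ID has changed."""
    latest_id = fetch_latest_id()
    if latest_id == held_id:
        return held_id, held_entries
    return latest_id, download(latest_id)


def customers_to_mark(customers: set[str], marked: set[str], entries: set[str]) -> set[str]:
    """Match only the end customers who aren't marked yet."""
    # Assumption: exact name equality stands in for real matching.
    return (customers - marked) & entries
```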

Anthropic can also retire a version. If you send a retired version’s ID to mark an end customer, the request returns a `400` error. Match the end customer against the newest version and mark them with that version’s ID.
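
A `400` error has other causes too, so the following sketch treats it as a possible retired version only when a newer ID exists. That heuristic is an assumption, and the `mark`, `fetch_latest_id`, and `is_on_list` callbacks are hypothetical.

```python
from typing import Callable, Optional


def mark_with_current_version(
    customer: str,
    held_id: str,
    mark: Callable[[str, str], int],  # Hypothetical: sends the mark, returns the status code.
    fetch_latest_id: Callable[[], str],  # Hypothetical: returns the newest elst_ ID.
    is_on_list: Callable[[str, str], bool],  # Hypothetical: matches against a version.
) -> Optional[str]:
    """Return the version ID used for the mark, or None if the customer no longer matches."""
    status = mark(customer, held_id)
    if 200 <= status < 300:
        return held_id
    if status != 400:
        raise RuntimeError(f"Update failed with status {status}")

    latest_id = fetch_latest_id()
    if latest_id == held_id:
        # Assumption: with no newer version, the 400 has a different cause.
        raise RuntimeError("Update failed with status 400")

    # Match again first, because the customer might not be on the newest version.
    if not is_on_list(customer, latest_id):
        return None
    status = mark(customer, latest_id)
    if not 200 <= status < 300:
        raise RuntimeError(f"Update failed with status {status}")
    return latest_id
```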

A new or retired version doesn’t change the marks you already made, so you don’t need to send them again. Unless Anthropic tells you otherwise, an end customer who was eligible when you first served them with ZDR stays eligible, even if they come off the list. For Claude Opus 5.6, an end customer must be eligible when you first serve them with ZDR on or after February 1, 2027.
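
One way to read this rule is that each end customer has a single date on which they must be eligible. The following sketch finds that date, assuming you keep a record of the dates you served the end customer with ZDR. The function and constant names are hypothetical.

```python
from datetime import date
from typing import Iterable, Optional

# Hypothetical constant: the date given for Claude Opus 5.6.
OPUS_5_6_START = date(2027, 2, 1)


def eligibility_date(
    zdr_dates: Iterable[date],  # Assumption: your own record of ZDR request dates.
    start: Optional[date] = None,
) -> Optional[date]:
    """Return the first ZDR date, counting only dates on or after start if it's given."""
    counted = [day for day in zdr_dates if start is None or day >= start]
    return min(counted, default=None)
```

For Claude Opus 5.6, pass `start=OPUS_5_6_START` so that earlier dates aren’t counted.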

To end ZDR for an end customer, stop sending their requests with ZDR. [Remove their mark](https://platform.claude.com/docs/en/manage-claude/user-profiles/check-eligibility#remove-a-mark) only if they don’t also [have Enterprise Frontier Safeguards through you](https://platform.claude.com/docs/en/manage-claude/enterprise-frontier-safeguards/platforms-eligibility-rules#customers-with-zdr).
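
The order and the condition can be sketched as follows. The `stop_zdr_traffic` and `remove_mark` callbacks and the `has_efs_through_you` flag are hypothetical stand-ins for your own routing, your update call, and your records.

```python
from typing import Callable


def end_zdr(
    profile_id: str,
    has_efs_through_you: bool,  # Hypothetical: from your own records.
    stop_zdr_traffic: Callable[[str], None],  # Hypothetical: changes your routing.
    remove_mark: Callable[[str], None],  # Hypothetical: clears the mark on the profile.
) -> bool:
    """End ZDR for one end customer and return True if the mark was removed."""
    # Always stop the ZDR requests first.
    stop_zdr_traffic(profile_id)
    if has_efs_through_you:
        # Keep the mark for end customers with Enterprise Frontier Safeguards through you.
        return False
    remove_mark(profile_id)
    return True
```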

### If you replace a user profile

Keep the same user profile for each end customer. If you need to replace it, don’t do so more than once in any 30-day period. [Mark the new user profile](https://platform.claude.com/docs/en/manage-claude/user-profiles/check-eligibility#mark-each-eligible-end-customer) before you send its ID.
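
The following sketch enforces both rules in your own code. It assumes you record the date of each replacement. The `mark` and `start_sending` callbacks are hypothetical.

```python
from datetime import date, timedelta
from typing import Callable, Optional

MIN_INTERVAL = timedelta(days=30)


def replace_profile(
    new_profile_id: str,
    last_replaced: Optional[date],  # None if the profile was never replaced.
    today: date,
    mark: Callable[[str], None],  # Hypothetical: marks the new profile.
    start_sending: Callable[[str], None],  # Hypothetical: switches requests to the new ID.
) -> date:
    """Replace an end customer's profile and return the date to record."""
    if last_replaced is not None and today - last_replaced < MIN_INTERVAL:
        raise ValueError("The profile was already replaced in the last 30 days")
    mark(new_profile_id)  # Mark first, so the ID is never sent unmarked.
    start_sending(new_profile_id)
    return today
```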

### If you need to remove a mark

First, stop sending that end customer’s requests with ZDR, because removing the mark doesn’t stop them. Then, update the user profile with the same beta header that you used to [mark the end customer](https://platform.claude.com/docs/en/manage-claude/user-profiles/check-eligibility#mark-each-eligible-end-customer), and set `efs_edc_20261119` to `null`:

<CodeGroup>
  ```bash cURL
  curl https://api.anthropic.com/v1/user_profiles/uprof_011CZkZCu8hGbp5mYRQgUmz9 \
    -H "Authorization: Bearer $(ant auth print-credentials --access-token)" \
    -H "anthropic-version: 2026-10-21" \
    -H "anthropic-beta: platform-efs-attestation-2026-11-05" \
    -H "content-type: application/json" \
    -d '{
      "policy_attestations": {
        "efs_edc_20261119": null
      }
    }'
  ```

  ```bash CLI
  ant beta:user-profiles update \
    --user-profile-id uprof_011CZkZCu8hGbp5mYRQgUmz9 \
    --beta platform-efs-attestation-2026-11-05 <<YAML
  policy_attestations:
    efs_edc_20261119: null
  YAML
  ```

  ```python Python
  import anthropic

  client = anthropic.Anthropic()

  profile = client.beta.user_profiles.update(
      "uprof_011CZkZCu8hGbp5mYRQgUmz9",
      policy_attestations={"efs_edc_20261119": None},
      betas=["platform-efs-attestation-2026-11-05"],
  )

  print(profile.policy_attestations)
  ```

  ```typescript TypeScript
  import Anthropic from "@anthropic-ai/sdk";

  const client = new Anthropic();

  const profile = await client.beta.userProfiles.update("uprof_011CZkZCu8hGbp5mYRQgUmz9", {
    policy_attestations: { efs_edc_20261119: null },
    betas: ["platform-efs-attestation-2026-11-05"]
  });

  console.log(profile.policy_attestations);
  ```

  ```csharp C#
  using System.Text.Json;
  using Anthropic;
  using Anthropic.Models.Beta.UserProfiles;

  AnthropicClient client = new();

  var profile = await client.Beta.UserProfiles.Update(
      "uprof_011CZkZCu8hGbp5mYRQgUmz9",
      new()
      {
          PolicyAttestations = new Dictionary<string, BetaUserProfilePolicyAttestationParams?>
          {
              ["efs_edc_20261119"] = null,
          },
          Betas = ["platform-efs-attestation-2026-11-05"],
      }
  );

  Console.WriteLine(JsonSerializer.Serialize(profile.PolicyAttestations));
  ```

  ```go Go
  package main

  import (
  	"context"
  	"fmt"
  	"log"

  	"github.com/anthropics/anthropic-sdk-go/v2"
  	"github.com/anthropics/anthropic-sdk-go/v2/packages/param"
  )

  func main() {
  	client := anthropic.NewClient()

  	profile, err := client.Beta.UserProfiles.Update(
  		context.Background(),
  		"uprof_011CZkZCu8hGbp5mYRQgUmz9",
  		anthropic.BetaUserProfileUpdateParams{
  			PolicyAttestations: map[string]anthropic.BetaUserProfilePolicyAttestationParamsUnion{
  				"efs_edc_20261119": param.NullStruct[anthropic.BetaUserProfilePolicyAttestationParamsUnion](),
  			},
  			Betas: []anthropic.AnthropicBeta{"platform-efs-attestation-2026-11-05"},
  		},
  	)
  	if err != nil {
  		log.Fatal(err)
  	}

  	fmt.Println(profile.JSON.PolicyAttestations.Raw())
  }
  ```

  ```java Java
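  import com.anthropic.client.AnthropicClient;
  import com.anthropic.client.okhttp.AnthropicOkHttpClient;
  import com.anthropic.core.JsonNull;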
  import com.anthropic.models.beta.userprofiles.UserProfileUpdateParams;

  void main() {
      AnthropicClient client = AnthropicOkHttpClient.fromEnv();

      var attestations = UserProfileUpdateParams.PolicyAttestations.builder()
          .putAdditionalProperty("efs_edc_20261119", JsonNull.of())
          .build();
      var params = UserProfileUpdateParams.builder()
          .policyAttestations(attestations)
          .addBeta("platform-efs-attestation-2026-11-05")
          .build();
      var profile = client.beta().userProfiles().update("uprof_011CZkZCu8hGbp5mYRQgUmz9", params);

      IO.println(profile.policyAttestations());
  }
  ```

  ```php PHP
  <?php

  require_once __DIR__ . '/vendor/autoload.php';

  use Anthropic\Client;

  $client = new Client();

  $profile = $client->beta->userProfiles->update(
      userProfileID: 'uprof_011CZkZCu8hGbp5mYRQgUmz9',
      policyAttestations: ['efs_edc_20261119' => null],
      betas: ['platform-efs-attestation-2026-11-05'],
  );

  echo json_encode($profile->policyAttestations, JSON_PRETTY_PRINT), PHP_EOL;
  ```

  ```ruby Ruby
  require "anthropic"

  client = Anthropic::Client.new

  profile = client.beta.user_profiles.update(
    "uprof_011CZkZCu8hGbp5mYRQgUmz9",
    policy_attestations: {
      efs_edc_20261119: nil
    },
    betas: ["platform-efs-attestation-2026-11-05"]
  )

  puts profile.policy_attestations
  ```

  ```rust Rust
  use anthropic::{
      Client,
      types::beta::{AnthropicBeta, user_profiles::UserProfileUpdateParams},
  };

  #[tokio::main]
  async fn main() -> anthropic::Result<()> {
      let client = Client::from_env()?;

      let params = UserProfileUpdateParams::new("uprof_011CZkZCu8hGbp5mYRQgUmz9")
          .policy_attestations([("efs_edc_20261119", None)])
          .add_beta(AnthropicBeta::PlatformEfsAttestation2026_11_05);
      let profile = client.beta().user_profiles().update(params).await?;

      println!("{:#?}", profile.policy_attestations);
      Ok(())
  }
  ```
</CodeGroup>

The response no longer shows `efs_edc_20261119` in `policy_attestations`.
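
To confirm the removal in code, you can check that the key is gone from the response. This is a minimal sketch in which `send_update` is a hypothetical callback that sends the JSON body with the beta header and returns the parsed response.

```python
import json
from typing import Callable

POLICY_KEY = "efs_edc_20261119"


def remove_mark(send_update: Callable[[str], dict]) -> None:
    """Hypothetical helper: clear the mark and confirm that the response omits it."""
    # json.dumps writes None as null.
    body = json.dumps({"policy_attestations": {POLICY_KEY: None}})
    profile = send_update(body)  # Hypothetical: returns the response as a dict.
    if POLICY_KEY in (profile.get("policy_attestations") or {}):
        raise RuntimeError("The response still shows the mark")
```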