---
title: Create user profiles and attribute requests
url: https://platform.claude.com/docs/en/manage-claude/user-profiles/attribute-requests
description: Create a user profile for each end customer and send its ID on every request for them. A safety restriction or ban can then apply to that one user profile.
---

User profiles let Anthropic tell each end customer’s API traffic apart from your own usage and from your other end customers’ traffic. That way, a safety enforcement action, such as a restriction or a ban, can apply to one user profile instead of your whole organization. You don’t need to give Anthropic identifying information about an end customer to create or use a user profile. If you aren’t sure that you need user profiles, see [How user profiles work](https://platform.claude.com/docs/en/manage-claude/user-profiles/how-user-profiles-work).

In the code that serves your end customers, create a user profile for each one with `POST /v1/user_profiles`. Store the opaque `uprof_` ID that the call returns, and send it on every request you make for that end customer. Then, check that those requests carry the ID.

If you use Claude through a cloud platform, that platform determines which organization holds your user profiles and how you send their IDs. Read [Use user profiles on a cloud platform](https://platform.claude.com/docs/en/manage-claude/user-profiles/platforms) before you create your first user profile.

Instead of writing the code yourself, you can use the `user-profiles` subcommand of the [Claude API skill](https://platform.claude.com/docs/en/agents-and-tools/agent-skills/claude-api-skill) bundled with Claude Code. It edits your code after you approve its plan and asks before it sends API requests to test the changes. Have an engineer review the new code. That code doesn’t send IDs until you turn on the setting that the subcommand names in its final report.

After you have everything listed in [Before you begin](https://platform.claude.com/docs/en/manage-claude/user-profiles/attribute-requests#before-you-begin), run `claude update`. Then, open Claude Code in the repository that builds your requests and run the subcommand:

```text
/claude-api user-profiles
```

## Before you begin

You need the following:

* **An organization for end-customer traffic:** You create user profiles in the organization that serves your end customers. To find out whether your own usage needs an organization of its own, ask your account team or, if you don’t have one, [Anthropic support](https://support.claude.com/en/articles/9015913-how-to-get-support).
* **Credentials to create and manage user profiles:** Use an access token for that organization with the `workspace:developer` scope, for example from [Workload Identity Federation](https://platform.claude.com/docs/en/manage-claude/workload-identity-federation). The credential also needs the [developer role or higher](https://platform.claude.com/docs/en/manage-claude/user-profiles/attribute-requests#which-role-a-credential-needs). You don’t need an Admin API key.
* **Credentials to send user profile IDs:** Any credential from that organization that can call the Messages API works.

## Decide who gets a user profile

Each end customer gets one user profile, so a company gets a single one rather than one for each person in it. Send its ID on every request you make for anyone at the company. To let Anthropic also tell apart requests from different people at one company, see [Identify one person within a company](https://platform.claude.com/docs/en/manage-claude/user-profiles/attribute-requests#identify-individual-users-within-a-company).

The `access_type` you set depends on whether the end customer uses your product or buys API access from you, such as through your gateway:

| The end customer | `access_type` |
| ----- | ----- |
| Uses your product | `application` (the default, set when you leave `access_type` out) |
| Is a company that buys API access from you | `passthrough` (not the default, so you have to send it) |

Your own usage doesn’t need a user profile.
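
A minimal sketch of this decision follows. The `Traffic` enum and the `create_body` helper are hypothetical names for a classification you keep yourself; only the `access_type` values come from the table.

```python
from enum import Enum
from typing import Optional


class Traffic(Enum):
    """Hypothetical classification of who the traffic is for."""

    OWN_USAGE = "own_usage"
    USES_PRODUCT = "uses_product"
    BUYS_API_ACCESS = "buys_api_access"


def create_body(traffic: Traffic) -> Optional[dict]:
    """Return the start of a create request body, or None if no profile is needed."""
    if traffic is Traffic.OWN_USAGE:
        return None
    if traffic is Traffic.BUYS_API_ACCESS:
        # passthrough isn't the default, so it has to be sent.
        return {"access_type": "passthrough"}
    # Leaving access_type out selects the default, application.
    return {}
```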

Don’t create a user profile for a workspace. A user profile belongs to your whole organization, so its ID works on requests through any workspace in the organization. The exception is a [workspace that has a different user profile attached](https://platform.claude.com/docs/en/manage-claude/user-profiles/attribute-requests#if-a-workspace-has-a-profile-attached). You can’t replace or remove that attachment.

## Create a user profile for each end customer

Create one user profile for each end customer before you send the first request that should be attributed to them. Onboarding is a common place to do it. Because `POST /v1/user_profiles` isn’t idempotent, every call creates a new user profile, even when `reference_id` (your own ID for the end customer) matches an existing one. Store the ID that the call returns and reuse it.

If you already have end customers without user profiles, see [Register an existing customer base](https://platform.claude.com/docs/en/manage-claude/user-profiles/attribute-requests#register-existing-end-customers).

### Details that a user profile can hold

Every field is optional, except that an end customer who buys API access from you needs `access_type` set to `passthrough`. Besides `access_type`, you can send `name`, `metadata`, and these fields in `external_user_details`: `entity_type`, `country`, `reference_id`, `onboarded_at`, `account_status`, `name_hash`, and `email_hash`. For each field’s type, format, and length limit, see the [Create a user profile](https://platform.claude.com/docs/en/api/user_profiles/create) reference.

Follow these rules as you fill them in:

* **Names:** If you send `name`, use the end customer’s real-world name. For a company, that’s its legal name, if you know it.
* **Names you can’t share:** Leave out `name` and send `external_user_details.name_hash` instead.
* **Email addresses:** Send `external_user_details.email_hash`, because a user profile has no field for the address itself.
* **Hashes:** Compute the hashes yourself with a function you choose. They let Anthropic see which of your user profiles share a name or email address. Because only values computed the same way match, use the same function for every user profile and handle case and whitespace the same way.
* **Country:** `country` is the end customer’s country, not yours.
* **Your own ID:** `reference_id` takes your own stable identifier for the end customer, and it doesn’t have to be unique.
* **Health information:** Don’t include protected health information (PHI) in a user profile, because the user profiles API [isn’t a HIPAA-eligible service](https://platform.claude.com/docs/en/manage-claude/api-and-data-retention#feature-eligibility).
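
One way to follow the hash rule is to normalize each value before you hash it. This sketch assumes HMAC-SHA256 with a key you keep, which is one possible choice rather than a requirement. The helper names and the key are hypothetical, and you should check the 64-character output against the field’s length limit in the reference.

```python
import hashlib
import hmac
import unicodedata


def normalize(value: str) -> str:
    """Apply one fixed treatment of Unicode form, whitespace, and case."""
    text = unicodedata.normalize("NFKC", value)
    return " ".join(text.split()).casefold()


def profile_hash(value: str, key: bytes) -> str:
    """Assumption: HMAC-SHA256 is the function you chose for every profile."""
    message = normalize(value).encode("utf-8")
    return hmac.new(key, message, hashlib.sha256).hexdigest()


# Hypothetical key. Load a real one from your secret store.
key = b"example-key"
details = {
    "name_hash": profile_hash("Example Corp", key),
    "email_hash": profile_hash("ops@example.com", key),
}
```

A keyed hash makes it harder for someone without the key to recover a value by hashing guesses. If you change the key or the normalization, new hashes stop matching the old ones.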

For more, see [What a user profile contains and how Anthropic uses it](https://platform.claude.com/docs/en/manage-claude/user-profiles/how-user-profiles-work#what-a-profile-contains-and-how-anthropic-uses-it).

<Warning>
  If you don’t know a value, leave it out instead of sending a placeholder. You can replace a value in `external_user_details` later, but you can’t clear it.
</Warning>
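
A small filter can keep unknown values out of the request. This sketch assumes your records mark an unknown value as `None` or an empty string, and `with_known_details` is a hypothetical helper.

```python
def with_known_details(body: dict, details: dict) -> dict:
    """Return a copy of body that carries only the details you know."""
    # Assumption: None and "" are how your records mark an unknown value.
    known = {name: value for name, value in details.items() if value not in (None, "")}
    result = dict(body)
    if known:
        result["external_user_details"] = known
    return result


body = with_known_details(
    {"access_type": "passthrough"},
    {"reference_id": "cust-8f2a1c", "country": "US", "entity_type": None},
)
```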

### Send the create request

This example creates a user profile for a company that buys API access from you, so it sets `access_type` to `passthrough`. For an `application` user profile, leave `access_type` out.

<CodeGroup>
  <CodeGroupItem>
    This sample and others like it on this page send an access token from `ANTHROPIC_AUTH_TOKEN`, such as a [Workload Identity Federation token](https://platform.claude.com/docs/en/manage-claude/workload-identity-federation#authenticate-from-your-workload). Set that variable only in the shell where you run them. The SDK and the CLI also read it, and it takes precedence over federation environment variables and federation profiles.

    ```bash cURL
    curl https://api.anthropic.com/v1/user_profiles \
      -H "Authorization: Bearer $ANTHROPIC_AUTH_TOKEN" \
      -H "anthropic-version: 2026-10-21" \
      -H "content-type: application/json" \
      -d '{
        "access_type": "passthrough",
        "external_user_details": {
          "reference_id": "cust-8f2a1c",
          "country": "US"
        }
      }'
    ```
  </CodeGroupItem>

  ```bash CLI
  ant user-profiles create \
    --access-type passthrough \
    --external-user-details '{reference_id: cust-8f2a1c, country: US}'
  ```

  ```python Python
  import anthropic

  client = anthropic.Anthropic()

  profile = client.user_profiles.create(
      access_type="passthrough",
      external_user_details={"reference_id": "cust-8f2a1c", "country": "US"},
  )

  print(profile.id)
  ```

  ```typescript TypeScript
  import Anthropic from "@anthropic-ai/sdk";

  const client = new Anthropic();

  const profile = await client.userProfiles.create({
    access_type: "passthrough",
    external_user_details: { reference_id: "cust-8f2a1c", country: "US" }
  });

  console.log(profile.id);
  ```

  ```csharp C#
  AnthropicClient client = new();

  var profile = await client.UserProfiles.Create(new()
  {
      AccessType = UserProfileAccessType.Passthrough,
      ExternalUserDetails = new()
      {
          ReferenceID = "cust-8f2a1c",
          Country = "US"
      }
  });

  Console.WriteLine(profile.ID);
  ```

  ```go Go
  package main

  import (
  	"context"
  	"fmt"
  	"log"

  	"github.com/anthropics/anthropic-sdk-go/v2"
  )

  func main() {
  	client := anthropic.NewClient()

  	profile, err := client.UserProfiles.New(context.Background(), anthropic.UserProfileNewParams{
  		AccessType: anthropic.UserProfileAccessTypePassthrough,
  		ExternalUserDetails: anthropic.UserProfileExternalUserDetailsParams{
  			ReferenceID: anthropic.String("cust-8f2a1c"),
  			Country:     anthropic.String("US"),
  		},
  	})
  	if err != nil {
  		log.Fatal(err)
  	}

  	fmt.Println(profile.ID)
  }
  ```

  ```java Java
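  import com.anthropic.client.AnthropicClient;
  import com.anthropic.client.okhttp.AnthropicOkHttpClient;
  import com.anthropic.models.userprofiles.UserProfileAccessType;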
  import com.anthropic.models.userprofiles.UserProfileCreateParams;
  import com.anthropic.models.userprofiles.UserProfileExternalUserDetailsParams;

  void main() {
      AnthropicClient client = AnthropicOkHttpClient.fromEnv();

      var params = UserProfileCreateParams.builder()
          .accessType(UserProfileAccessType.PASSTHROUGH)
          .externalUserDetails(UserProfileExternalUserDetailsParams.builder()
              .referenceId("cust-8f2a1c")
              .country("US")
              .build())
          .build();
      var profile = client.userProfiles().create(params);

      IO.println(profile.id());
      // ...
  }
  ```

  ```php PHP
  <?php

  require_once __DIR__ . '/vendor/autoload.php';

  use Anthropic\Client;

  $client = new Client();

  $profile = $client->userProfiles->create(
      accessType: 'passthrough',
      externalUserDetails: ['referenceID' => 'cust-8f2a1c', 'country' => 'US'],
  );

  echo $profile->id, PHP_EOL;
  ```

  ```ruby Ruby
  require "anthropic"

  client = Anthropic::Client.new

  profile = client.user_profiles.create(
    access_type: :passthrough,
    external_user_details: { reference_id: "cust-8f2a1c", country: "US" }
  )

  puts profile.id
  ```

  ```rust Rust
  let client = Client::from_env()?;

  let details = UserProfileExternalUserDetailsParams::new()
      .reference_id("cust-8f2a1c")
      .country("US");
  let params = UserProfileCreateParams::new()
      .access_type(UserProfileAccessType::Passthrough)
      .external_user_details(details);
  let profile = client.user_profiles().create(params).await?;

  println!("{}", profile.id);
  ```
</CodeGroup>

You get the new user profile back, abridged here:

```json
{
  "type": "user_profile",
  "id": "uprof_011CZkZCu8hGbp5mYRQgUmz9",
  "name": null,
  "access_type": "passthrough",
  "external_user_details": {
    "reference_id": "cust-8f2a1c",
    "onboarded_at": null,
    "account_status": null,
    "entity_type": null,
    "country": "US",
    "name_hash": null,
    "email_hash": null
  },
  "metadata": {},
  "programs": {
    "cyber": null
  },
  "enforcement_status": "unrestricted",
  "enforcement_actions": [],
  "created_at": "2026-03-15T10:00:00Z",
  "updated_at": "2026-03-15T10:00:00Z"
}
```

Store the `id` on your customer record and have your service instances read it from there, rather than each creating its own user profile.
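
The following sketch shows one way to create the user profile once and reuse its ID. The `customers` table, its columns, and the `create` callback are assumptions. In your code, `create` would wrap the create request and return the new `id`, and the table would live in a database that all instances share.

```python
import sqlite3
from typing import Callable

# Hypothetical schema: customers(customer_id TEXT PRIMARY KEY, profile_id TEXT)
SELECT = "SELECT profile_id FROM customers WHERE customer_id = ?"


def get_or_create_profile_id(
    db: sqlite3.Connection, customer_id: str, create: Callable[[str], str]
) -> str:
    row = db.execute(SELECT, (customer_id,)).fetchone()
    if row is None:
        raise KeyError(customer_id)
    if row[0] is not None:
        return row[0]  # Reuse the stored ID and skip the create call.

    new_id = create(customer_id)
    with db:  # Commits on success and rolls back on error.
        # Write only if no other instance has stored an ID in the meantime.
        db.execute(
            "UPDATE customers SET profile_id = ? "
            "WHERE customer_id = ? AND profile_id IS NULL",
            (new_id, customer_id),
        )
    # Read back the stored value, which may come from another instance.
    return db.execute(SELECT, (customer_id,)).fetchone()[0]
```

Two instances can still both call `create` at the same moment. The conditional update means they agree on one stored ID, and the other user profile goes unused.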

Anthropic sets the following fields itself, so leave them out of your request:

* `programs`: The end customer’s status in each Anthropic program that the API reports, such as the Cyber Verification Program. Attribution doesn’t use this field. For what its values mean, see a [user profile’s program statuses](https://platform.claude.com/docs/en/manage-claude/user-profiles-verification-portal#after-the-end-customer-links-the-profile).
* `enforcement_status` and `enforcement_actions`: Restrictions or bans that Anthropic has open on the user profile. See [Check whether Anthropic has restricted or banned a user profile](https://platform.claude.com/docs/en/manage-claude/user-profiles/manage-profiles#check-whether-anthropic-has-restricted-or-banned-a-profile).

### Register an existing customer base

An organization can hold any number of user profiles, but creating them is rate limited. If you go over the limit, the API returns a `429` error with a `retry-after` header. Before you register an existing customer base in bulk, contact your Anthropic account team, who can raise the limit for it.
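
A bulk job can wait out the limit instead of failing. In this sketch, `RateLimited` and `create` are hypothetical: `create` sends one create request and raises `RateLimited` on a `429`. The `retry-after` value is a number of seconds.

```python
import time
from typing import Callable


class RateLimited(Exception):
    """Hypothetical error that your create wrapper raises on a 429."""

    def __init__(self, retry_after: float):
        super().__init__(f"retry after {retry_after} seconds")
        self.retry_after = retry_after  # Seconds from retry-after.


def create_when_allowed(
    customer_id: str,
    create: Callable[[str], str],
    sleep: Callable[[float], None] = time.sleep,
    max_attempts: int = 5,
) -> str:
    for attempt in range(1, max_attempts + 1):
        try:
            return create(customer_id)
        except RateLimited as err:
            if attempt == max_attempts:
                raise
            sleep(err.retry_after)
    raise ValueError("max_attempts must be at least 1")
```

The loop retries only on a `429`. Other failures pass through, because repeating a create call that might have succeeded can add a second user profile.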

## Attribute each request

Send the user profile’s `uprof_` ID, not your own ID for the end customer, in the `anthropic-user-profile-id` header on every request you make for them. The SDK and the [`ant` CLI](https://platform.claude.com/docs/en/cli-sdks-libraries/cli/quickstart) add the header for you when you set `user_profile_id` (Java: `.userProfileId()`; PHP: `userProfileID`; C# and Go: `UserProfileID`; CLI: `--user-profile-id`).

Take the ID from your own record of the signed-in end customer, never from a value their client sends. Otherwise, one end customer could send requests under another’s user profile. Set the ID in one shared place, such as your gateway or API client wrapper.
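
In a gateway, that shared place might look like this sketch. `Session`, `profile_ids`, and `outbound_headers` are hypothetical, and the sketch assumes your own authentication sets `session.customer_id`.

```python
from dataclasses import dataclass

HEADER = "anthropic-user-profile-id"


@dataclass(frozen=True)
class Session:
    """Hypothetical record that your server builds after it authenticates a caller."""

    customer_id: str


def outbound_headers(session: Session, profile_ids: dict, client_headers: dict) -> dict:
    # Drop any profile ID the client sent. HTTP header names are case-insensitive.
    headers = {k: v for k, v in client_headers.items() if k.lower() != HEADER}
    # A missing record raises KeyError rather than sending an unattributed request.
    headers[HEADER] = profile_ids[session.customer_id]
    return headers
```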

<CodeGroup>
  ```bash cURL
  curl https://api.anthropic.com/v1/messages \
    -H "Authorization: Bearer $ANTHROPIC_AUTH_TOKEN" \
    -H "anthropic-version: 2026-10-21" \
    -H "anthropic-user-profile-id: $PROFILE_ID" \
    -H "content-type: application/json" \
    -d '{
      "model": "claude-opus-5-6",
      "max_tokens": 1024,
      "messages": [
        {"role": "user", "content": "Hello, Claude"}
      ]
    }'
  ```

  ```bash CLI
  ant messages create \
    --model claude-opus-5-6 \
    --max-tokens 1024 \
    --message '{role: user, content: "Hello, Claude"}' \
    --user-profile-id "$PROFILE_ID"
  ```

  ```python Python
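  import os

  import anthropic

  client = anthropic.Anthropic()
  # Assumes PROFILE_ID is set. In production, read the ID from your customer record.
  profile_id = os.environ["PROFILE_ID"]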

  message = client.messages.create(
      model="claude-opus-5-6",
      max_tokens=1024,
      messages=[{"role": "user", "content": "Hello, Claude"}],
      user_profile_id=profile_id,
  )

  print(message)
  ```

  ```typescript TypeScript
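  import Anthropic from "@anthropic-ai/sdk";

  const client = new Anthropic();
  // Assumes PROFILE_ID is set. In production, read the ID from your customer record.
  const profileId = process.env.PROFILE_ID;
  if (!profileId) throw new Error("PROFILE_ID is not set");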

  const message = await client.messages.create({
    model: "claude-opus-5-6",
    max_tokens: 1024,
    messages: [{ role: "user", content: "Hello, Claude" }],
    user_profile_id: profileId
  });

  console.log(message);
  ```

  ```csharp C#
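  using System;
  using Anthropic;
  using Anthropic.Models.Messages;

  AnthropicClient client = new();
  // Assumes PROFILE_ID is set. In production, read the ID from your customer record.
  var profileId = Environment.GetEnvironmentVariable("PROFILE_ID")
      ?? throw new InvalidOperationException("PROFILE_ID is not set");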

  var parameters = new MessageCreateParams
  {
      Model = Model.ClaudeOpus5_6,
      MaxTokens = 1024,
      Messages = [new UserMessageParam { Content = "Hello, Claude" }],
      UserProfileID = profileId
  };
  var message = await client.Messages.Create(parameters);

  Console.WriteLine(message);
  ```

  ```go Go
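  package main

  import (
  	"context"
  	"fmt"
  	"log"
  	"os"

  	"github.com/anthropics/anthropic-sdk-go/v2"
  )

  func main() {
  	client := anthropic.NewClient()
  	// Assumes PROFILE_ID is set. In production, read the ID from your customer record.
  	profileID := os.Getenv("PROFILE_ID")

  	message, err := client.Messages.New(context.Background(), anthropic.MessageNewParams{
  		Model:     anthropic.ModelClaudeOpus5_6,
  		MaxTokens: 1024,
  		Messages: []anthropic.MessageParam{
  			anthropic.NewUserMessage(anthropic.NewTextBlock("Hello, Claude")),
  		},
  		UserProfileID: anthropic.String(profileID),
  	})
  	if err != nil {
  		log.Fatal(err)
  	}

  	fmt.Println(message)
  }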
  ```

  ```java Java
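  import com.anthropic.client.AnthropicClient;
  import com.anthropic.client.okhttp.AnthropicOkHttpClient;
  import com.anthropic.models.messages.MessageCreateParams;
  import com.anthropic.models.messages.Model;

  void main() {
      AnthropicClient client = AnthropicOkHttpClient.fromEnv();
      // Assumes PROFILE_ID is set. In production, read the ID from your customer record.
      String profileId = System.getenv("PROFILE_ID");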

      var params = MessageCreateParams.builder()
          .model(Model.CLAUDE_OPUS_5_6)
          .maxTokens(1024L)
          .addUserMessage("Hello, Claude")
          .userProfileId(profileId)
          .build();
      var message = client.messages().create(params);

      IO.println(message);
  }
  ```

  ```php PHP
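  <?php

  require_once __DIR__ . '/vendor/autoload.php';

  use Anthropic\Client;
  use Anthropic\Messages\Model;

  $client = new Client();
  // Assumes PROFILE_ID is set. In production, read the ID from your customer record.
  $profileId = getenv('PROFILE_ID') ?: throw new RuntimeException('PROFILE_ID is not set');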

  $message = $client->messages->create(
      maxTokens: 1024,
      messages: [['role' => 'user', 'content' => 'Hello, Claude']],
      model: Model::CLAUDE_OPUS_5_6,
      userProfileID: $profileId,
  );

  echo json_encode($message, JSON_PRETTY_PRINT), PHP_EOL;
  ```

  ```ruby Ruby
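  require "anthropic"

  client = Anthropic::Client.new
  # Assumes PROFILE_ID is set. In production, read the ID from your customer record.
  profile_id = ENV.fetch("PROFILE_ID")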

  message = client.messages.create(
    model: Anthropic::Model::CLAUDE_OPUS_5_6,
    max_tokens: 1024,
    messages: [{ role: "user", content: "Hello, Claude" }],
    user_profile_id: profile_id
  )

  puts message
  ```

  ```rust Rust
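  let client = Client::from_env()?;
  // Assumes PROFILE_ID is set. In production, read the ID from your customer record.
  let profile_id = std::env::var("PROFILE_ID").expect("PROFILE_ID is not set");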

  let question = MessageParam::user("Hello, Claude");
  let params = MessageCreateParams::builder()
      .model(Model::ClaudeOpus5_6)
      .max_tokens(1024)
      .messages([question])
      .user_profile_id(&profile_id)
      .build();
  let message = client.messages().create(params).await?;

  println!("{message:#?}");
  ```
</CodeGroup>

Send the header the same way on [token counting](https://platform.claude.com/docs/en/build-with-claude/token-counting), [Message Batches](https://platform.claude.com/docs/en/build-with-claude/batch-processing), and [OpenAI SDK compatibility](https://platform.claude.com/docs/en/cli-sdks-libraries/libraries/openai-sdk) requests. On `/v1/chat/completions`, the API ignores `user_profile_id` in the request body, so use the header there too. A batch’s header applies to every request in it, so put only one end customer’s requests in each batch.
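
If your queue mixes end customers, split it before you create batches. This sketch assumes each queued item is a `(customer_id, request)` pair and that `profile_ids` maps your customer IDs to user profile IDs. All of these names are hypothetical.

```python
from collections import defaultdict


def split_by_profile(queue: list, profile_ids: dict) -> dict:
    """Group batch requests so that each group has one user profile ID."""
    batches = defaultdict(list)
    for customer_id, request in queue:  # Assumed shape of a queued item.
        batches[profile_ids[customer_id]].append(request)
    return dict(batches)


batches = split_by_profile(
    [
        ("cust-1", {"custom_id": "r1"}),
        ("cust-2", {"custom_id": "r2"}),
        ("cust-1", {"custom_id": "r3"}),
    ],
    {"cust-1": "uprof_a", "cust-2": "uprof_b"},  # Placeholder IDs.
)
```

Create one batch for each key, and send that key in the header.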

On Amazon Bedrock, the [ID goes in the request body](https://platform.claude.com/docs/en/manage-claude/user-profiles/platforms#amazon-bedrock) instead. For other cloud platforms, see [Use user profiles on a cloud platform](https://platform.claude.com/docs/en/manage-claude/user-profiles/platforms). To send the ID from the Claude Agent SDK or Claude Code, see [If you use the Claude Agent SDK or Claude Code](https://platform.claude.com/docs/en/manage-claude/user-profiles/attribute-requests#if-you-use-the-agent-sdk-or-claude-code). Claude Managed Agents sessions [ignore user profile IDs](https://platform.claude.com/docs/en/manage-claude/user-profiles/attribute-requests#if-you-use-claude-managed-agents).

Here’s how the API handles the ID:

* **No ID:** The request isn’t attributed to any end customer.
* **A malformed or unrecognized ID:** The Claude API rejects the request with a `400`. See [If a request returns a `400`](https://platform.claude.com/docs/en/manage-claude/user-profiles/attribute-requests#if-a-request-returns-a-400).
* **A mid-conversation switch to or from a `passthrough` ID:** The conversation can lose its earlier thinking blocks. See [If the ID changes during a conversation](https://platform.claude.com/docs/en/manage-claude/user-profiles/attribute-requests#if-the-id-changes-during-a-conversation).

To bill a user profile’s requests to that customer’s own Claude organization, see [Linked billing](https://platform.claude.com/docs/en/manage-claude/oauth-apps/linked-billing).

### Identify one person within a company

A company’s user profile stands for the company, not the person a request comes from. If a request comes from one person you can identify, also set [`metadata.user_id`](https://platform.claude.com/docs/en/api/messages/create) on the Messages request to an identifier for them. That field sits in the request’s own `metadata` object, not in the user profile’s `metadata` field. The identifier is optional.
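
This sketch shows where the two identifiers go in the arguments to `client.messages.create`. The `attribution_params` helper and the sample values are hypothetical, and it assumes `person_id` is an opaque ID from your own records.

```python
from typing import Optional


def attribution_params(profile_id: str, person_id: Optional[str] = None) -> dict:
    """Hypothetical helper: extra keyword arguments for a Messages request."""
    params = {"user_profile_id": profile_id}  # Identifies the company.
    if person_id is not None:
        # Identifies the person, in the request's own metadata object.
        params["metadata"] = {"user_id": person_id}
    return params


params = attribution_params("uprof_a", "person-42")  # Placeholder values.
```

Pass the result along with your other arguments, as in `client.messages.create(..., **params)`.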

## Check that your end customers’ requests carry a user profile ID

A successful response doesn’t prove that the user profile ID reached the API, because the response doesn’t repeat the ID. A code path you missed can leave the ID out, and a proxy or gateway can drop the header.

On the Claude API and Claude Models on Google Cloud (Anthropic managed), you can measure what Anthropic received with a usage report. Call the [usage endpoint](https://platform.claude.com/docs/en/manage-claude/usage-cost-analytics-api#usage-endpoint) with `group_by[]=user_profile_id`, `limit=1000`, no `time_bucket_width`, and a short, recent range, such as one day. The [Usage and Cost Analytics API](https://platform.claude.com/docs/en/manage-claude/usage-cost-analytics-api) is in beta, so check its page for the beta header and the credentials to send.

The report has a row for each user profile with usage. One more row, whose `user_profile_id` is `null`, covers the usage that named no user profile. Page through the whole report, then compare that row’s `requests` with the total across all rows. Before you trust the result, see [If you measure with the usage report](https://platform.claude.com/docs/en/manage-claude/user-profiles/attribute-requests#if-you-measure-with-the-usage-report).
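
The comparison is a short calculation. This sketch assumes you’ve collected the rows from every page into one list of dictionaries with `user_profile_id` and `requests` keys. The function name and the numbers are made up for illustration.

```python
def attributed_share(rows: list) -> float:
    """Fraction of requests that named a user profile."""
    total = sum(row["requests"] for row in rows)
    if total == 0:
        raise ValueError("the report has no requests")
    unattributed = sum(
        row["requests"] for row in rows if row["user_profile_id"] is None
    )
    return (total - unattributed) / total


# Illustrative rows, not real report data.
rows = [
    {"user_profile_id": "uprof_a", "requests": 700},
    {"user_profile_id": "uprof_b", "requests": 250},
    {"user_profile_id": None, "requests": 50},
]
print(attributed_share(rows))  # 0.95
```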

You can also check in these ways, which don’t need the usage report:

* **Count in your own logs:** Log the ID with each request, and then count the end-customer requests that went out without it. Your logs show what you sent, though, not what arrived.
* **Test each code path:** Send one request with a malformed ID, such as `not-a-profile`, and the same request with a real ID. If the first returns a `400` and the second succeeds, the API reads the ID on that path. If the first succeeds, the API isn’t reading the ID on that path.
* **Spot-check one request:** On the Claude API, open a request on the [**Logs**](https://platform.claude.com/messages/logs) page in the Claude Console. If the request carried a user profile ID, the page shows it as **User profile**. The page lists Messages API requests from the last 30 days, but not batch, Claude Code, Claude Agent SDK, or Claude Managed Agents requests.
* **Ask for confirmation:** Ask your account team what share of your end-customer requests carry a user profile ID.
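
The code path test can be sketched as a two-request probe. It assumes a hypothetical `send` function that sends the same request through one code path with the given ID and returns the HTTP status code.

```python
from typing import Callable, Optional


def path_reads_id(send: Callable[[str], int], real_id: str) -> Optional[bool]:
    """True if the API reads the ID, False if it doesn't, None if unclear."""
    malformed_status = send("not-a-profile")  # send is your own wrapper.
    if 200 <= malformed_status < 300:
        return False  # A malformed ID was accepted, so it wasn't read.
    if malformed_status == 400 and 200 <= send(real_id) < 300:
        return True
    return None  # The request may be failing for an unrelated reason.
```

The second request matters because a `400` alone could come from some other problem with the request.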

If you want to offer zero data retention, continue with [Offer zero data retention to your end customers](https://platform.claude.com/docs/en/manage-claude/user-profiles/offer-zero-data-retention).

## Rules and special cases

### Which role a credential needs

These rules apply to a credential that creates or manages user profiles:

* **If the credential belongs to a person:** They need the developer, admin, owner, or primary owner role in the organization.
* **If the credential belongs to a service account:** The developer or admin role in the organization or the workspace works.

### If a workspace has a user profile attached

Once a workspace has a user profile attached, every inference request through it must carry that user profile’s ID. The API rejects a request with a different ID or none.

To [delete the user profile](https://platform.claude.com/docs/en/manage-claude/user-profiles/manage-profiles#delete-a-profile), you first have to archive the workspace, and archiving can’t be undone. See [If the user profile is attached to a workspace](https://platform.claude.com/docs/en/manage-claude/user-profiles/manage-profiles#if-the-user-profile-is-attached-to-a-workspace).

You attach a user profile by setting `user_profile_id` in [Create Workspace](https://platform.claude.com/docs/en/api/organization/workspaces/create) or [Update Workspace](https://platform.claude.com/docs/en/api/organization/workspaces/update).

### If the ID changes during a conversation

Send the same `passthrough` user profile ID on every request in a conversation. A switch between that ID and any other ID, or no ID, has these effects:

* **Thinking blocks:** The API can drop earlier blocks, as it does with [blocks from another account](https://platform.claude.com/docs/en/build-with-claude/preserved-thinking#account-bound-thinking). Claude then answers without that reasoning.
* **Token counting:** The count can leave out those blocks, so send the ID when you count tokens too.
* **Message threads:** If you use a [message thread](https://platform.claude.com/docs/en/build-with-claude/message-threads), a request to continue it returns a `404` error. The SDK thread helper then [replays the conversation in a new thread](https://platform.claude.com/docs/en/build-with-claude/message-threads#recover).

When you first start sending an end customer’s `passthrough` ID, expect these effects in their conversations already in progress. Send the ID anyway.
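
To spot such a switch, for example to log it, you can compare the ID from a conversation’s previous request with the one you’re about to send. This sketch assumes you track which of your IDs are `passthrough` and use `None` for no ID. The function name is hypothetical.

```python
from typing import Optional


def is_passthrough_switch(
    previous: Optional[str], current: Optional[str], passthrough_ids: set
) -> bool:
    """True if the ID changes to or from a passthrough ID mid-conversation."""
    if previous == current:
        return False
    # Assumption: passthrough_ids comes from your own customer records.
    return previous in passthrough_ids or current in passthrough_ids
```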

### If a request returns a `400`

The Claude API and Claude Platform on AWS check the ID on every request. So do Claude Models on Google Cloud (Anthropic managed) and Microsoft Foundry deployments [hosted on Anthropic](https://platform.claude.com/docs/en/build-with-claude/claude-in-microsoft-foundry#hosting-options). If the check fails, they return a `400` error of type `invalid_request_error`. The check can fail in cases such as these:

* The ID is malformed.
* Outside Microsoft Foundry, the request and the user profile come from different organizations. Both organizations can be yours, such as one on the Claude API and one on Claude Platform on AWS. Your Anthropic account team can set up one organization to share its user profiles with the other.
* On a Microsoft Foundry deployment hosted on Anthropic, the [organization that holds your Foundry resource isn’t linked](https://platform.claude.com/docs/en/manage-claude/user-profiles/platforms#microsoft-foundry) to the one that created the user profile.

For Claude Models on Google Cloud (Google managed) and Amazon Bedrock, see [How each platform checks the ID](https://platform.claude.com/docs/en/manage-claude/user-profiles/platforms#how-each-platform-checks-the-id).

### If you send a batch

Unless the workspace has a [user profile attached](https://platform.claude.com/docs/en/manage-claude/user-profiles/attribute-requests#if-a-workspace-has-a-profile-attached), creating a message batch checks only the ID’s format. If a well-formed ID would fail the [rest of the check](https://platform.claude.com/docs/en/manage-claude/user-profiles/attribute-requests#if-a-request-returns-a-400), the batch is still created. Each request in it then fails with an `errored` result that contains an `invalid_request_error`.
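
Because creation can succeed anyway, look for this failure in the batch results. The sketch assumes JSON Lines results where the error type is nested at `result.error.error.type`; confirm that shape in the batch processing documentation. The function name is hypothetical.

```python
import json
from typing import Iterable


def all_invalid_requests(result_lines: Iterable[str]) -> bool:
    """True if every result errored with invalid_request_error."""
    results = [json.loads(line)["result"] for line in result_lines if line.strip()]
    return bool(results) and all(
        result["type"] == "errored"
        # Assumption: the error type sits at result.error.error.type.
        and result["error"]["error"]["type"] == "invalid_request_error"
        for result in results
    )
```

A `True` result suggests checking the ID first, though requests can fail with `invalid_request_error` for other reasons too.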

### If a create call times out

Because the SDK can retry a request that times out, one create call can leave you with two user profiles. Store and send only the ID the response returns. The other user profile is harmless, and you can delete it.
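
If you set `reference_id`, you can use it to find likely leftovers. This sketch assumes you already have the user profiles as dictionaries in the shape of the create response, and that `stored` maps each `reference_id` to the ID you saved. The names are hypothetical.

```python
def likely_duplicates(profiles: list, stored: dict) -> list:
    """IDs that share a reference_id with a stored profile but aren't stored."""
    saved_ids = set(stored.values())
    return [
        profile["id"]
        for profile in profiles
        # Assumption: every profile has an external_user_details object.
        if profile["external_user_details"].get("reference_id") in stored
        and profile["id"] not in saved_ids
    ]
```

Review the list before you delete anything, because `reference_id` doesn’t have to be unique.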

### If you measure with the usage report

Keep these limits of the report in mind:

* **Only a `null` row:** The report might leave out your user profiles, so [use the other checks](https://platform.claude.com/docs/en/manage-claude/user-profiles/attribute-requests#check-your-traffic).
* **Other usage in the `null` row:** This row also counts usage that isn’t a request, such as code execution container time. To separate it out, also group by `product` and ignore the rows whose `product` is `null`.
* **Range:** A long range can time out, and it also counts traffic from before you started sending user profile IDs.
* **Delay:** Data typically appears within 4 hours and can take up to 24 hours. See [Data freshness](https://platform.claude.com/docs/en/manage-claude/usage-cost-analytics-api#data-freshness).
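
The first two limits can be handled in code. This sketch assumes a report grouped by both `user_profile_id` and `product`, collected into a list of dictionaries. The function name and the `product` value are placeholders.

```python
from typing import Optional


def usable_rows(rows: list) -> Optional[list]:
    """Rows that count requests, or None if you should use the other checks."""
    # Rows with a null product hold usage that isn't a request.
    counted = [row for row in rows if row["product"] is not None]
    if all(row["user_profile_id"] is None for row in counted):
        return None  # No user profile rows, so the report may be leaving them out.
    return counted


# Illustrative rows with a placeholder product name.
kept = usable_rows([
    {"user_profile_id": "uprof_a", "product": "example", "requests": 90},
    {"user_profile_id": None, "product": "example", "requests": 10},
    {"user_profile_id": None, "product": None, "requests": 5},
])
```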

### If you use Claude Managed Agents

[Claude Managed Agents](https://platform.claude.com/docs/en/managed-agents/overview) sessions ignore the user profile ID header, so their usage isn’t attributed to an end customer. If you use them to serve end customers, contact your account team.

### If you use the Claude Agent SDK or Claude Code

Add `anthropic-user-profile-id` as a [custom header](https://code.claude.com/docs/en/env-vars) on the requests that the Claude Agent SDK or Claude Code makes. A custom header applies to the whole process, so run a separate process for each end customer. Use a credential from the organization that created the user profile, not a claude.ai login. On Amazon Bedrock, contact your account team instead.
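
A minimal sketch of one process per end customer follows. It assumes the `ANTHROPIC_CUSTOM_HEADERS` environment variable in `Name: Value` format and the `claude -p` non-interactive mode, so confirm both in the Claude Code documentation. The helper names are hypothetical.

```python
import os
import subprocess
from typing import Mapping, Optional


def env_for_customer(profile_id: str, base: Optional[Mapping] = None) -> dict:
    """Copy the environment so one customer's header can't leak to another."""
    env = dict(os.environ if base is None else base)
    # Assumption: variable name and format. This replaces any existing value.
    env["ANTHROPIC_CUSTOM_HEADERS"] = f"anthropic-user-profile-id: {profile_id}"
    return env


def run_for_customer(profile_id: str, prompt: str) -> str:
    """Start a separate Claude Code process for this end customer."""
    result = subprocess.run(
        ["claude", "-p", prompt],  # Assumption: claude is on PATH.
        env=env_for_customer(profile_id),
        capture_output=True,
        text=True,
        check=True,
    )
    return result.stdout
```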