---
title: How user profiles work
url: https://platform.claude.com/docs/en/manage-claude/user-profiles/how-user-profiles-work
description: User profiles let Anthropic tell your customers' traffic apart from yours and from each other, with no identifying information required. Learn when you need them.
---

A user profile lets Anthropic tell one customer’s requests apart from your own requests and from those of your other customers, whether that customer is a person or a company. This matters when your customers (“end customers”) use Claude through your product or platform, because their requests arrive under your organization. With a user profile for each end customer, a safety restriction or ban can apply to one user profile instead of your whole organization. Creating and using a user profile doesn’t require identifying information about the end customer.

## How it works

Suppose your platform serves two companies through your organization. You create a user profile for each company and send that user profile’s ID on the company’s requests. If one company’s requests lead to a safety enforcement action, such as a [restriction or a ban](https://platform.claude.com/docs/en/manage-claude/user-profiles/manage-profiles#check-whether-anthropic-has-restricted-or-banned-a-profile), the action can apply to that company’s user profile. When it does, the other company’s requests are unaffected.

Without user profiles, all of those requests arrive under your organization, and at most a free-text [`metadata.user_id`](https://platform.claude.com/docs/en/api/messages/create) tells them apart. Because Anthropic runs automated safety classifiers over API traffic, a single end customer can trigger an enforcement action that applies to your whole organization.
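
The following toy model sketches the difference in scope. It isn’t how Anthropic implements enforcement: the `Request` class, both functions, and all IDs are hypothetical. An action can apply to a user profile, and the model shows the case where it does.

```python
from dataclasses import dataclass
from typing import Optional


@dataclass(frozen=True)
class Request:
    """Hypothetical stand-in for one API request."""

    organization: str
    user_profile_id: Optional[str] = None


def enforcement_target(request: Request) -> str:
    # The case shown here: the action applies to the request's user profile.
    # Without a user profile, it can apply to the whole organization.
    return request.user_profile_id or request.organization


def is_affected(request: Request, restricted: set[str]) -> bool:
    # A request is affected if its organization or its profile is restricted.
    return request.organization in restricted or request.user_profile_id in restricted


# With user profiles (hypothetical IDs), company A triggers an action.
a_with = Request("my-org", "uprof_company_a")
b_with = Request("my-org", "uprof_company_b")
b_affected_with = is_affected(b_with, {enforcement_target(a_with)})  # False

# Without user profiles, the same action can land on the shared organization.
a_without = Request("my-org")
b_without = Request("my-org")
b_affected_without = is_affected(b_without, {enforcement_target(a_without)})  # True
```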

You create a user profile once for each end customer, and Anthropic gives it an opaque ID that holds none of the details you provide. You send that ID on every request you make for that end customer. Any details you add, such as a name or metadata, are optional. To start, see [Create user profiles and attribute requests](https://platform.claude.com/docs/en/manage-claude/user-profiles/attribute-requests).
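
One way to follow the create-once pattern is to store a mapping from your own customer key to the user profile ID. This is a minimal sketch: `ProfileRegistry`, the `create_profile` callback, the customer keys, and the fake IDs are all hypothetical, and the callback stands in for your real create request.

```python
import itertools
from typing import Callable


class ProfileRegistry:
    """Hypothetical helper that keeps one user profile ID per end customer."""

    def __init__(self, create_profile: Callable[[], str]) -> None:
        # Assumption: create_profile creates a user profile and returns its ID.
        self._create_profile = create_profile
        self._ids: dict[str, str] = {}

    def profile_id_for(self, customer_key: str) -> str:
        # Create the user profile only the first time this customer is seen.
        if customer_key not in self._ids:
            self._ids[customer_key] = self._create_profile()
        return self._ids[customer_key]


# A fake creator with made-up IDs stands in for the real API call.
counter = itertools.count(1)
registry = ProfileRegistry(lambda: f"uprof_fake_{next(counter)}")

first_a = registry.profile_id_for("company-a")   # creates uprof_fake_1
first_b = registry.profile_id_for("company-b")   # creates uprof_fake_2
second_a = registry.profile_id_for("company-a")  # reuses uprof_fake_1
```

The in-memory dictionary is only for illustration. A real service would likely keep the mapping in durable storage so that a restart doesn’t create a second user profile for the same end customer.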

On their own, user profiles don’t change billing or pricing. If you use [Linked billing](https://platform.claude.com/docs/en/manage-claude/oauth-apps/linked-billing), a user profile is also how you identify the customer to bill.

### What a user profile contains and how Anthropic uses it

A user profile contains only what you send about the end customer, plus any [program status](https://platform.claude.com/docs/en/manage-claude/user-profiles-verification-portal#after-the-end-customer-links-the-profile) or enforcement status that Anthropic sets. It doesn’t contain conversation content. Anthropic uses the details you send to attribute requests, to monitor for abuse, to enforce the [Usage Policy](https://www.anthropic.com/legal/aup), and to enable applications for, and access to, trusted access programs. Anthropic doesn’t verify the details.

Anthropic processes user profiles in accordance with the [Privacy Policy](https://www.anthropic.com/legal/privacy). The [feature eligibility tables](https://platform.claude.com/docs/en/manage-claude/api-and-data-retention#feature-eligibility) cover how long Anthropic keeps user profile data.

How much you send is up to you, because every field is optional. A [`POST /v1/user_profiles`](https://platform.claude.com/docs/en/api/user_profiles/create) request can even send an empty JSON object, `{}`. Without an `access_type`, the request creates an [`application` user profile](https://platform.claude.com/docs/en/manage-claude/user-profiles/attribute-requests#decide-who-gets-a-profile), the type for end customers who use your product. A fuller request body adds details about the end customer:

```json
{
  "external_user_details": {
    "entity_type": "individual",
    "country": "ES",
    "reference_id": "user-4821",
    "onboarded_at": "2026-03-15T10:00:00Z",
    "account_status": "active",
    "email_hash": "8fac453d04351152e705c17d1ce2a0f079400e2a0edf662e97d803427fd608c9"
  },
  "metadata": {
    "plan": "pro"
  }
}
```

Either request returns the user profile with its `uprof_` ID, as in the [example response](https://platform.claude.com/docs/en/manage-claude/user-profiles/attribute-requests#send-the-create-request). For the rules on these fields, see [Details that a user profile can hold](https://platform.claude.com/docs/en/manage-claude/user-profiles/attribute-requests#what-to-tell-anthropic-about-an-end-customer).
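
As a rough sketch, you can build both kinds of create request with the Python standard library, leaving out anything you don’t want to send. The path and field names come from this page. The base URL and headers match the examples in the user profiles API reference. The helper names and the API key are hypothetical, and the code builds the requests without sending them.

```python
import json
import urllib.request
from typing import Any, Optional

BASE_URL = "https://api.anthropic.com"


def build_body(
    details: Optional[dict[str, Any]] = None,
    metadata: Optional[dict[str, str]] = None,
) -> dict[str, Any]:
    """Hypothetical helper: include only the optional objects you provide."""
    body: dict[str, Any] = {}
    if details:
        body["external_user_details"] = details
    if metadata:
        body["metadata"] = metadata
    return body


def build_create_request(api_key: str, body: dict[str, Any]) -> urllib.request.Request:
    """Hypothetical helper: prepare, but don't send, POST /v1/user_profiles."""
    return urllib.request.Request(
        f"{BASE_URL}/v1/user_profiles",
        data=json.dumps(body).encode("utf-8"),
        headers={
            "Authorization": f"Bearer {api_key}",
            "anthropic-version": "2026-10-21",
            "content-type": "application/json",
        },
        method="POST",
    )


# Minimal request: the body is an empty JSON object.
minimal = build_create_request("placeholder-key", build_body())

# Fuller request: a few optional details plus metadata.
fuller = build_create_request(
    "placeholder-key",
    build_body(
        details={"entity_type": "individual", "reference_id": "user-4821"},
        metadata={"plan": "pro"},
    ),
)
```

Neither body sets `access_type`, so each would create an `application` user profile.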

## When to use it

User profiles are for you if you offer Claude in a product or service to people outside your company. This includes gateways, routers, and resellers.

Whether you need user profiles depends on who the requests are for:

| Requests | User profiles |
| ----- | ----- |
| For end customers who get [zero data retention (ZDR)](https://platform.claude.com/docs/en/manage-claude/user-profiles/offer-zero-data-retention) from you on [certain models](https://platform.claude.com/docs/en/manage-claude/api-and-data-retention#model-specific-data-retention-requirements) | Required |
| For end customers who use an Anthropic program, such as the Cyber Verification Program, through your platform | Required |
| For your other end customers | Required if Anthropic has told you that your platform must use user profiles |
| For your own usage | Not needed |
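
The table can be read as a small decision function. This sketch only restates its four rows; the function and its flags are hypothetical names, and it assumes you already know the value of each flag.

```python
def user_profile_required(
    *,
    own_usage: bool = False,
    zdr_on_certain_model: bool = False,
    uses_anthropic_program: bool = False,
    told_by_anthropic: bool = False,
) -> bool:
    """Hypothetical helper that mirrors the table's rows."""
    # Your own usage doesn't need a user profile.
    if own_usage:
        return False
    # ZDR on certain models, or an Anthropic program, requires one.
    if zdr_on_certain_model or uses_anthropic_program:
        return True
    # Other end customers need one if Anthropic has told you so.
    return told_by_anthropic


internal_tool = user_profile_required(own_usage=True)                 # False
program_member = user_profile_required(uses_anthropic_program=True)   # True
other_customer = user_profile_required(told_by_anthropic=False)       # False
```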

On [certain models](https://platform.claude.com/docs/en/manage-claude/api-and-data-retention#model-specific-data-retention-requirements), you need ZDR terms before you offer end customers ZDR in [promptable offerings](https://platform.claude.com/docs/en/manage-claude/user-profiles/promptable-offerings). Ask your account team whether this applies to the models you offer and by what date you need to set up user profiles. You don’t need the [ZDR terms](https://platform.claude.com/docs/en/manage-claude/user-profiles/offer-zero-data-retention) to offer any model with standard data retention.

An end customer’s approval for an Anthropic program, such as the [Cyber Verification Program](https://support.claude.com/en/articles/14604842), belongs to the end customer, not to your platform. To learn how that approval might apply through your platform, see [Send an end customer a link to the Verification Portal](https://platform.claude.com/docs/en/manage-claude/user-profiles-verification-portal).

If Anthropic hasn’t told you that your platform needs user profiles, or you aren’t sure about part of your product, ask your account team. If you don’t have one, ask [Anthropic support](https://support.claude.com/en/articles/9015913-how-to-get-support).

End users are the people outside your company who use your product or service. If your end users can’t direct or prompt the model, ask your account team before you create any user profiles.

If you offer end customers [Enterprise Frontier Safeguards](https://platform.claude.com/docs/en/manage-claude/enterprise-frontier-safeguards/overview) or offer them zero data retention on [certain models](https://platform.claude.com/docs/en/manage-claude/api-and-data-retention#model-specific-data-retention-requirements), first [classify each offering](https://platform.claude.com/docs/en/manage-claude/user-profiles/promptable-offerings#classify-an-offering). The classification sets how many user profiles you need.
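
To see how these prerequisites combine for one offering, here is a rough checklist sketch. The `Offering` class, its fields, the step labels, and the order of the steps are hypothetical. It assumes `promptable` holds the result of your classification, and it doesn’t replace your account team’s guidance.

```python
from dataclasses import dataclass


@dataclass(frozen=True)
class Offering:
    """Hypothetical description of one product you offer to end customers."""

    end_users_can_prompt: bool = True
    enterprise_frontier_safeguards: bool = False
    zdr_on_certain_model: bool = False
    promptable: bool = False  # Assumption: set from your own classification.


def prerequisites(offering: Offering) -> list[str]:
    steps: list[str] = []
    # Either of these features means you classify the offering first.
    if offering.enterprise_frontier_safeguards or offering.zdr_on_certain_model:
        steps.append("classify the offering")
    # ZDR on certain models in a promptable offering needs the ZDR terms.
    if offering.zdr_on_certain_model and offering.promptable:
        steps.append("get the ZDR terms")
    # End users who can't direct or prompt the model: check before creating profiles.
    if not offering.end_users_can_prompt:
        steps.append("ask your account team")
    return steps


zdr_chat = prerequisites(Offering(zdr_on_certain_model=True, promptable=True))
# ['classify the offering', 'get the ZDR terms']
```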