---
title: Let end customers apply for zero data retention
url: https://platform.claude.com/docs/en/manage-claude/user-profiles/end-customer-applications
description: Send end customers a link to apply to Anthropic for zero data retention (ZDR) and move their traffic after Anthropic approves them.
---

Follow these steps if Anthropic told you that your customers (“end customers”) apply to Anthropic directly for zero data retention (ZDR) on [Covered Models](https://platform.claude.com/docs/en/manage-claude/api-and-data-retention#model-specific-data-retention-requirements). Each end customer applies in the [Verification Portal](https://portal.anthropic.com) from an enrollment link that you send. Anthropic reviews each application, which can take several weeks.

Your Legacy ZDR arrangement provides ZDR, and the terms you accept in step 2 extend it to the Covered Models that those terms cover. Anthropic’s approval determines which end customers can use ZDR on those models.

Complete steps 1 and 2 once, and repeat steps 3–6 for each end customer.

Some cases take a different route:

* **You check and mark end customers yourself:** Follow [Check which end customers are eligible](https://platform.claude.com/docs/en/manage-claude/user-profiles/check-eligibility) instead.
* **Your end users can’t direct or prompt the model:** Read [If your end users can’t direct or prompt the model](https://platform.claude.com/docs/en/manage-claude/user-profiles/check-eligibility#if-your-end-users-cant-prompt-the-model) first.
* **You use a cloud platform:** Read [If you use a cloud platform](https://platform.claude.com/docs/en/manage-claude/user-profiles/end-customer-applications#cloud-platforms) first.
* **An end customer wants Enterprise Frontier Safeguards too:** Follow this page for ZDR. For Enterprise Frontier Safeguards, follow [Onboard a customer who applies to Anthropic](https://platform.claude.com/docs/en/manage-claude/enterprise-frontier-safeguards/platforms-onboard#customers-who-apply).

## Who can apply

Refer only end customers that need ZDR and are likely to qualify.

The application is for an end customer that meets all of these conditions:

* It’s an established company that Anthropic can verify from public records.
* It has a direct agreement with you.
* It uses your product for its own internal business use.

A company that buys API access from you (a `passthrough` user profile) can’t get ZDR this way. See [Decide who gets a user profile](https://platform.claude.com/docs/en/manage-claude/user-profiles/attribute-requests#decide-who-gets-a-profile).
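
If you screen many end customers, you can encode these conditions as a check before you refer anyone. The following is a minimal sketch, assuming you keep these facts in your own records. `EndCustomer`, its fields, and `should_refer` are hypothetical names, not part of the API, and passing the check doesn’t mean that Anthropic will approve the application.

```python
from dataclasses import dataclass


@dataclass
class EndCustomer:
    # Hypothetical fields from your own customer records, not API fields.
    needs_zdr: bool
    publicly_verifiable: bool  # Established company, verifiable from public records
    direct_agreement: bool  # Has a direct agreement with you
    internal_use: bool  # Uses your product for its own internal business use
    buys_api_access: bool  # Corresponds to a passthrough user profile


def should_refer(customer: EndCustomer) -> bool:
    """Return True if the customer meets every condition for a referral."""
    # Companies that buy API access from you can't get ZDR this way.
    if customer.buys_api_access:
        return False
    return (
        customer.needs_zdr
        and customer.publicly_verifiable
        and customer.direct_agreement
        and customer.internal_use
    )


print(should_refer(EndCustomer(True, True, True, True, False)))  # True
print(should_refer(EndCustomer(True, True, True, True, True)))  # False
```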

End customers fill in the Enterprise Frontier Safeguards application under **Programs** in the portal, even if they need only ZDR.

## Before you begin

You need the following:

* **A Legacy ZDR arrangement:** The organization that serves end customers needs a [Legacy ZDR arrangement](https://platform.claude.com/docs/en/manage-claude/api-and-data-retention#zero-data-retention-zdr-scope). If it has none, ask your account team.
* **Your company’s approval:** Anthropic must approve your company for [Enterprise Frontier Safeguards](https://platform.claude.com/docs/en/manage-claude/enterprise-frontier-safeguards/overview). You don’t have to set it up, and you can accept the terms in step 2 before you’re approved. If your company isn’t approved, [apply for Enterprise Frontier Safeguards](https://platform.claude.com/docs/en/manage-claude/enterprise-frontier-safeguards/apply).
* **An organization that creates user profiles and links:** It must be on the Claude API, be set to [**Customer use**](https://platform.claude.com/docs/en/manage-claude/enterprise-frontier-safeguards/setup-console#accept-the-terms-steps) in the portal, and not have [HIPAA readiness](https://platform.claude.com/docs/en/manage-claude/api-and-data-retention#hipaa-readiness). It’s usually the organization that serves end customers. If you have none, ask your account team.
* **An admin who can accept the terms:** Find out [who can accept the terms](https://platform.claude.com/docs/en/manage-claude/user-profiles/check-eligibility#accept-the-terms) and how to open the Verification Portal.

## 1. Separate your traffic

You need two workspaces: one with ZDR for approved end customers, and one with 30-day retention for all others. Create and test them with the steps in [Separate eligible traffic](https://platform.claude.com/docs/en/manage-claude/user-profiles/check-eligibility#separate-eligible-traffic). On this path, “eligible” means that Anthropic approved the end customer.

Until Anthropic approves an end customer, use the workspace with 30-day retention for all of their requests to the models that your terms cover.

If Anthropic has given you a later date for a specific model, separate that model’s traffic by that date instead. To use that model with ZDR before that date, accept the terms in step 2. If you also use other models that the terms cover, separate their traffic before you accept.
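
One way to apply these rules is to list the covered models whose traffic you still need to separate. This sketch assumes that you track each covered model you use, and it treats a later date as due on that day. `ModelUsage`, `models_to_separate`, the model names, and the dates are hypothetical.

```python
from dataclasses import dataclass
from datetime import date
from typing import Optional


@dataclass
class ModelUsage:
    # Hypothetical record for one covered model that you use.
    name: str
    separated: bool  # True once its traffic is split across the two workspaces
    later_date: Optional[date] = None  # Set only if Anthropic gave you a later date


def models_to_separate(models: list[ModelUsage], today: date) -> list[str]:
    """Return the models whose traffic must be separated now."""
    return [
        model.name
        for model in models
        if not model.separated
        # Assumption: a later date counts as due on the day itself.
        and (model.later_date is None or model.later_date <= today)
    ]


usage = [
    ModelUsage("model-a", separated=False),
    ModelUsage("model-b", separated=False, later_date=date(2030, 6, 1)),
    ModelUsage("model-c", separated=True),
]
print(models_to_separate(usage, today=date(2030, 1, 1)))  # ['model-a']
```

In this example, `model-a` has no later date, so you’d separate its traffic before you accept the terms. `model-b` can wait until its date.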

## 2. Accept the terms

<Warning>
  Finish step 1 first, unless you use only a model that has a later date. Accepting the terms turns on ZDR access to the models they cover in every workspace without 30-day retention, including the Default Workspace. End customers who aren’t approved would get ZDR if their requests go through one of those workspaces.
</Warning>

Have the admin [accept the **Platform Zero Data Retention terms**](https://platform.claude.com/docs/en/manage-claude/user-profiles/check-eligibility#accept-the-terms) in the Verification Portal. The Enterprise Frontier Safeguards terms don’t replace them. If the terms don’t appear in the portal, ask your account team.

Then, [check that access is on](https://platform.claude.com/docs/en/manage-claude/user-profiles/check-eligibility#check-access). Don’t move any end customer’s traffic until step 6.

## 3. Create user profiles

[Create a user profile for each end customer](https://platform.claude.com/docs/en/manage-claude/user-profiles/attribute-requests#create-a-profile-for-each-end-customer) with `access_type` set to `application`, the default. The parameter is `accessType` in Java and PHP, `AccessType` in C# and Go, and `--access-type` in the CLI. Then, [attribute each request](https://platform.claude.com/docs/en/manage-claude/user-profiles/attribute-requests#attribute-each-request) for that end customer with the user profile’s ID.
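
You need each user profile’s ID again to create links and check approvals, so it helps to store it next to your own customer ID. The following sketch creates a user profile only once per end customer. `profile_id_for`, `store`, and `create_profile` are hypothetical: `create_profile` stands in for your call that creates a user profile and returns its ID, and the dictionary stands in for your database.

```python
from typing import Callable


def profile_id_for(
    customer_id: str,
    store: dict[str, str],
    create_profile: Callable[..., str],  # Hypothetical wrapper around the create call
) -> str:
    """Return the customer's user profile ID, creating the profile if needed."""
    if customer_id not in store:
        # application is the default, but setting it makes the intent explicit.
        store[customer_id] = create_profile(access_type="application")
    return store[customer_id]


store: dict[str, str] = {}


def fake_create_profile(access_type: str) -> str:
    # Stand-in that returns made-up IDs instead of calling the API.
    return f"profile-{len(store) + 1}"


print(profile_id_for("customer-1", store, fake_create_profile))  # profile-1
print(profile_id_for("customer-1", store, fake_create_profile))  # profile-1
```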

## 4. Send the enrollment link

Send links only to the end customers that [Who can apply](https://platform.claude.com/docs/en/manage-claude/user-profiles/end-customer-applications#who-can-apply) describes.

First, send the end customer [Apply from a vendor’s link](https://platform.claude.com/docs/en/manage-claude/enterprise-frontier-safeguards/apply-from-a-link), so that they can gather what the application asks for.

When they’re ready, [create an enrollment link](https://platform.claude.com/docs/en/manage-claude/user-profiles-verification-portal#create-the-link) for their user profile. Only an admin of their Anthropic organization can apply. If they have no organization, they create one from the link. If Anthropic already approved the end customer, they only link the user profile and don’t apply again.

If creating the link returns a `404` and the user profile ID is correct, check that you accepted the terms and that the organization is set to **Customer use**. Access can take a few minutes to turn on. If the error continues, ask your account team.
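
Because access can lag by a few minutes, a bounded retry can cover that window without hiding a lasting error. This is a minimal sketch: `create_link`, `NotFound`, and `create_link_with_retry` are hypothetical names, and the attempt count and delay are illustrative values, not recommendations from Anthropic.

```python
import time
from typing import Callable


class NotFound(Exception):
    """Hypothetical error that your create_link wrapper raises on a 404."""


def create_link_with_retry(
    create_link: Callable[[str], str],  # Hypothetical wrapper that returns the link
    profile_id: str,
    attempts: int = 5,  # Assumption: illustrative value
    delay_seconds: float = 60,  # Assumption: illustrative value
    sleep: Callable[[float], None] = time.sleep,
) -> str:
    """Retry on 404 while access turns on, then re-raise the last error."""
    for _ in range(attempts - 1):
        try:
            return create_link(profile_id)
        except NotFound:
            sleep(delay_seconds)
    # Final attempt: let NotFound propagate so that someone can investigate.
    return create_link(profile_id)
```

Retrying helps only with the delay. It doesn’t fix a wrong user profile ID, unaccepted terms, or an organization that isn’t set to **Customer use**.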

## 5. Check for approval

Don’t send a beta whose name starts with `user-profiles-`, because some of these betas leave the approval status out of the response. [Retrieve each user profile](https://platform.claude.com/docs/en/api/user_profiles/retrieve) by its ID, because the list call doesn’t return the status:

<CodeGroup>
  <CodeGroupItem>
    This sample gets an access token from [CLI sign-in](https://platform.claude.com/docs/en/cli-sdks-libraries/cli/authentication). A workload sends its [federation token](https://platform.claude.com/docs/en/manage-claude/workload-identity-federation#authenticate-from-your-workload) instead, and a key holder sends a Developer API key in the `x-api-key` header.

    ```bash cURL
    curl "https://api.anthropic.com/v1/user_profiles/$PROFILE_ID" \
      -H "Authorization: Bearer $(ant auth print-credentials --access-token)" \
      -H "anthropic-version: 2026-10-21"
    ```
  </CodeGroupItem>

  ```bash CLI
  ant user-profiles retrieve --user-profile-id "$PROFILE_ID"
  ```

  ```python Python
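  import os

  import anthropic

  client = anthropic.Anthropic()
  profile_id = os.environ["PROFILE_ID"]  # The end customer's user profile ID

  profile = client.user_profiles.retrieve(profile_id)

  print(profile.programs)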
  ```

  ```typescript TypeScript
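  import Anthropic from "@anthropic-ai/sdk";

  const client = new Anthropic();
  const profileId = process.env.PROFILE_ID!; // The end customer's user profile ID

  const profile = await client.userProfiles.retrieve(profileId);

  console.log(profile.programs);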
  ```

  ```csharp C#
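  using System;
  using Anthropic;

  AnthropicClient client = new();
  // The end customer's user profile ID
  var profileId = Environment.GetEnvironmentVariable("PROFILE_ID")!;

  var profile = await client.UserProfiles.Retrieve(profileId);

  Console.WriteLine(profile.Programs);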
  ```

  ```go Go
  client := anthropic.NewClient()

  profile, err := client.UserProfiles.Get(
  	context.Background(),
  	profileID,
  	anthropic.UserProfileGetParams{},
  )
  if err != nil {
  	log.Fatal(err)
  }

  fmt.Println(profile.Programs.RawJSON())
  ```

  ```java Java
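  import com.anthropic.client.AnthropicClient;
  import com.anthropic.client.okhttp.AnthropicOkHttpClient;

  void main() {
      AnthropicClient client = AnthropicOkHttpClient.fromEnv();
      String profileId = System.getenv("PROFILE_ID"); // The end customer's user profile ID

      var profile = client.userProfiles().retrieve(profileId);
      IO.println(profile.programs());
  }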
  ```

  ```php PHP
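  <?php
  require __DIR__ . '/vendor/autoload.php';

  use Anthropic\Client;

  $client = new Client();
  $profileId = getenv('PROFILE_ID'); // The end customer's user profile ID
  $profile = $client->userProfiles->retrieve($profileId);

  echo json_encode($profile->programs, JSON_PRETTY_PRINT), PHP_EOL;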
  ```

  ```ruby Ruby
  require "anthropic"

  client = Anthropic::Client.new
  profile_id = ENV.fetch("PROFILE_ID") # The end customer's user profile ID

  profile = client.user_profiles.retrieve(profile_id)

  puts profile.programs
  ```

  ```rust Rust
  let client = Client::from_env()?;

  let profile = client.user_profiles().retrieve(&profile_id).await?;

  println!("{:#?}", profile.programs);
  ```
</CodeGroup>
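
If your code adds a shared list of betas to every request, you can filter that list for this call. The following sketch builds the headers from the cURL sample and drops any `user-profiles-` beta. It assumes that you send betas as a comma-separated `anthropic-beta` header. `retrieve_headers`, the token, and the beta names are hypothetical.

```python
from collections.abc import Iterable


def retrieve_headers(access_token: str, betas: Iterable[str] = ()) -> dict[str, str]:
    """Build headers for retrieving a user profile with its status."""
    headers = {
        "Authorization": f"Bearer {access_token}",
        "anthropic-version": "2026-10-21",
    }
    # Some user-profiles- betas leave the status out, so drop all of them.
    kept = [beta for beta in betas if not beta.startswith("user-profiles-")]
    if kept:
        # Assumption: betas go in one comma-separated anthropic-beta header.
        headers["anthropic-beta"] = ",".join(kept)
    return headers


# Made-up token and beta names, for illustration only.
headers = retrieve_headers("example-token", ["user-profiles-example", "other-example"])
print(headers["anthropic-beta"])  # other-example
```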

In the response, read the status of the data retention exemption. For an approved end customer, it looks like this:

```json
{
  "programs": {
    "efs": {
      "features": {
        "data_retention_exemption": {
          "status": "active"
        }
      }
    }
  }
}
```
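
The status can be absent, so read it without assuming that every nested key exists. This is a minimal sketch that works on the response parsed as a dictionary and follows the path in the JSON above. `exemption_status` is a hypothetical helper, not an SDK method.

```python
import json
from typing import Any, Optional

# Path to the status, taken from the example response.
STATUS_PATH = ("programs", "efs", "features", "data_retention_exemption", "status")


def exemption_status(profile: dict[str, Any]) -> Optional[str]:
    """Return the exemption status, or None if any part of the path is missing."""
    node: Any = profile
    for key in STATUS_PATH:
        if not isinstance(node, dict):
            return None
        node = node.get(key)
    return node if isinstance(node, str) else None


approved = json.loads(
    '{"programs": {"efs": {"features":'
    ' {"data_retention_exemption": {"status": "active"}}}}}'
)
print(exemption_status(approved))  # active
print(exemption_status({"programs": {}}))  # None
```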

If the status is `active`, go to step 6. If it has any other value or is missing, keep the end customer’s requests in the workspace with 30-day retention. The response doesn’t say why the status isn’t `active`, so check the following in order:

1. Ask the end customer whether their application is in review, declined, or still approved.
2. Ask whether they linked the user profile to the organization that Anthropic approved.
3. Check that you meet every requirement in [Before you begin](https://platform.claude.com/docs/en/manage-claude/user-profiles/end-customer-applications#before-you-begin), that you [accepted the terms](https://platform.claude.com/docs/en/manage-claude/user-profiles/end-customer-applications#accept-the-terms), and that you [set the access type](https://platform.claude.com/docs/en/manage-claude/user-profiles/end-customer-applications#create-user-profiles) to `application`.
4. If the end customer is approved and the status still isn’t `active`, ask your account team to have Anthropic check the user profile.

## 6. Move the traffic

When the status is `active`, send the end customer’s requests through the workspace with ZDR. If the end customer serves Claude to their own customers, only their internal use gets ZDR. Keep their other requests in the workspace with 30-day retention. Tell the end customer that ZDR applies only after you move their traffic.
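
The routing rule can be sketched as a small function that defaults to 30-day retention. It assumes that you can tell an end customer’s internal requests apart from the ones that serve their own customers. `choose_workspace` and the workspace labels are hypothetical; map the labels to your own workspace credentials.

```python
from typing import Optional

# Hypothetical labels for the two workspaces from step 1.
ZDR_WORKSPACE = "zdr"
RETENTION_WORKSPACE = "30-day-retention"


def choose_workspace(status: Optional[str], internal_use: bool) -> str:
    """Pick the workspace for one request from an end customer."""
    # ZDR needs both an active status and internal use.
    if status == "active" and internal_use:
        return ZDR_WORKSPACE
    # Any other status, a missing status, or non-internal use keeps retention.
    return RETENTION_WORKSPACE


print(choose_workspace("active", internal_use=True))  # zdr
print(choose_workspace("active", internal_use=False))  # 30-day-retention
print(choose_workspace(None, internal_use=True))  # 30-day-retention
```

The function matches `active` exactly instead of excluding known values, so an unfamiliar status never routes a request to the workspace with ZDR.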

## Keep checking approvals

Anthropic can withdraw an approval, and a request sent through the wrong workspace doesn’t return an error. Check each end customer’s status on a schedule. If it’s no longer `active`, move their requests back to the workspace with 30-day retention.
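
A scheduled job might compare the user profiles that you route through the workspace with ZDR against their current status. In this sketch, `profiles_to_move_back` is a hypothetical helper, and `fetch_status` stands in for your code that retrieves one user profile by ID and returns its status. The IDs and statuses are made up.

```python
from collections.abc import Callable, Iterable
from typing import Optional


def profiles_to_move_back(
    zdr_profile_ids: Iterable[str],
    fetch_status: Callable[[str], Optional[str]],  # Hypothetical per-ID lookup
) -> list[str]:
    """Return the profiles on ZDR whose status is no longer active."""
    # One lookup per ID, because the list call doesn't return the status.
    return [pid for pid in zdr_profile_ids if fetch_status(pid) != "active"]


# Made-up data: profile-2 has no status anymore.
statuses = {"profile-1": "active", "profile-2": None}
print(profiles_to_move_back(statuses, statuses.get))  # ['profile-2']
```

If `fetch_status` raises an error, this sketch stops instead of treating the failed lookup as a withdrawn approval. How to retry or alert in that case is up to you.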

## Stop offering ZDR to an end customer

Tell the end customer first. Then, move their requests to the workspace with 30-day retention.

## If you use a cloud platform

Contact your account team before step 2, because they might need to set up access first. You still create user profiles and links from an organization on the Claude API. On Claude Models on Google Cloud (Google managed), [keep ZDR off the project](https://platform.claude.com/docs/en/manage-claude/user-profiles/check-eligibility#keep-zdr-off-a-google-cloud-project) that serves end customers who aren’t approved.

On Claude Models on Google Cloud (Google managed) and Amazon Bedrock, you also need linked Google Cloud projects or AWS accounts, which you can’t unlink yourself. Link the ones that [Use user profiles on a cloud platform](https://platform.claude.com/docs/en/manage-claude/user-profiles/platforms) names. On Microsoft Foundry, ask your account team to [link your Foundry organization](https://platform.claude.com/docs/en/manage-claude/user-profiles/platforms#microsoft-foundry).

On all three, ZDR can cover the whole account, project, or subscription, so ask your account team how to send approved traffic. To turn on ZDR on Amazon Bedrock, see [Set up ZDR for your end customers](https://platform.claude.com/docs/en/manage-claude/user-profiles/offer-zero-data-retention?cloud=aws_bedrock#set-up-zdr).