---
title: Offer zero data retention to your end customers
url: https://platform.claude.com/docs/en/manage-claude/user-profiles/offer-zero-data-retention
description: Accept the terms, check which end customers are eligible, and split traffic into workspaces so you can offer them zero data retention (ZDR).
---

Some companies can offer [zero data retention (ZDR)](https://platform.claude.com/docs/en/manage-claude/api-and-data-retention#zero-data-retention-zdr-scope) to their customers (“end customers”) on [certain models](https://platform.claude.com/docs/en/manage-claude/api-and-data-retention#model-specific-data-retention-requirements). To offer it in [promptable offerings](https://platform.claude.com/docs/en/manage-claude/user-profiles/promptable-offerings), you must accept terms and check which end customers are eligible.

<Where cloud="claude" label="Claude Platform">

On Claude Platform, ZDR applies to a workspace. For the steps, see [Set up ZDR for your end customers](https://platform.claude.com/docs/en/manage-claude/user-profiles/offer-zero-data-retention#set-up-zdr).

</Where>

<Where cloud="aws gcp" label="Claude Platform on AWS or Claude Models on Google Cloud (Anthropic managed)">

On Claude Platform on AWS and Claude Models on Google Cloud (Anthropic managed), ZDR applies to a workspace. For the steps, see [Set up ZDR for your end customers](https://platform.claude.com/docs/en/manage-claude/user-profiles/offer-zero-data-retention#set-up-zdr).

</Where>

<Where cloud="aws_bedrock" label="Amazon Bedrock">

On Amazon Bedrock, ZDR applies to a whole AWS account. For the steps, see [Set up ZDR for your end customers](https://platform.claude.com/docs/en/manage-claude/user-profiles/offer-zero-data-retention#set-up-zdr).

</Where>

<Where cloud="google_vertex_ai" label="Claude Models on Google Cloud (Google managed)">

On Claude Models on Google Cloud (Google managed), ZDR can cover a whole Google Cloud project. For the steps, see [Set up ZDR for your end customers](https://platform.claude.com/docs/en/manage-claude/user-profiles/offer-zero-data-retention#set-up-zdr).

</Where>

If Anthropic told you that your end customers apply to Anthropic directly, follow [Let end customers apply for zero data retention](https://platform.claude.com/docs/en/manage-claude/user-profiles/end-customer-applications) instead.

Complete the steps on this page before you offer an end customer ZDR on these models. If Anthropic has given you a later date for a specific model, complete the steps for that model by that date instead. You might still need to accept the terms before that date.

## When to offer ZDR

Offer ZDR to eligible end customers when you run their requests on [models that require data retention](https://platform.claude.com/docs/en/manage-claude/api-and-data-retention#model-specific-data-retention-requirements). To find out whether your company can offer it, start with [Set up ZDR for your end customers](https://platform.claude.com/docs/en/manage-claude/user-profiles/offer-zero-data-retention#set-up-zdr).

If the people who use your product can’t direct or prompt the model, first [check whether you need the terms](https://platform.claude.com/docs/en/manage-claude/user-profiles/check-eligibility#if-your-end-users-cant-prompt-the-model).

## How offering ZDR works

On the models that your terms cover, offer ZDR only to eligible business customers. Not all end customers are eligible, and having a user profile doesn’t make an end customer eligible.

For those models, you [separate requests into two groups](https://platform.claude.com/docs/en/manage-claude/user-profiles/check-eligibility#separate-eligible-traffic), for example with a separate workspace for each group:

| End customers | Data retention for their requests |
| ----- | ----- |
| Eligible | ZDR |
| Not eligible | Standard |

If an end customer serves Claude to their own customers, only their internal use can get ZDR.
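
The following minimal sketch shows this routing rule, assuming that you use one workspace for each group. The workspace names, the `pick_workspace` function, and its `yes` and `internal` values are hypothetical. Your own records would supply the inputs.

```bash
# Hypothetical workspace names: replace them with your own.
ZDR_WORKSPACE="end-customers-zdr"
STANDARD_WORKSPACE="end-customers-standard"

# Hypothetical helper. Arguments:
#   $1: "yes" if you recorded the end customer as eligible
#   $2: "internal" for the end customer's own use,
#       "downstream" for traffic from their own customers
pick_workspace() {
  if [ "$1" = "yes" ] && [ "$2" = "internal" ]; then
    printf '%s\n' "$ZDR_WORKSPACE"
  else
    # Any other value, including an empty one, gets standard retention.
    printf '%s\n' "$STANDARD_WORKSPACE"
  fi
}

pick_workspace yes internal    # end-customers-zdr
pick_workspace yes downstream  # end-customers-standard
pick_workspace no internal     # end-customers-standard
```

Standard retention is the default here, so a missing or unexpected value never sends a request to the ZDR group.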

## Before you begin

To offer ZDR, you need the following. You can get the terms before you finish setting up the first two items.

* **An organization for end-customer traffic:** To find out whether your own usage needs a separate organization, see [Separate eligible traffic](https://platform.claude.com/docs/en/manage-claude/user-profiles/check-eligibility#separate-eligible-traffic).
* **User profile IDs on requests:** Send a user profile ID on requests for the end customers you offer ZDR to. To do that, [create user profiles and attribute requests](https://platform.claude.com/docs/en/manage-claude/user-profiles/attribute-requests), then [check your traffic](https://platform.claude.com/docs/en/manage-claude/user-profiles/attribute-requests#check-your-traffic). On a cloud platform, check [what to link first](https://platform.claude.com/docs/en/manage-claude/user-profiles/platforms).
* **An admin who can accept the terms:** Find out [who can accept the terms](https://platform.claude.com/docs/en/manage-claude/user-profiles/check-eligibility#accept-the-terms) and how to open the Verification Portal.

## Set up ZDR for your end customers

<Where cloud="claude aws gcp google_vertex_ai" label="Claude Platform or Claude Platform on AWS or Claude Models on Google Cloud (Anthropic managed) or Claude Models on Google Cloud (Google managed)">

Follow these steps to accept the terms, mark eligible end customers, and move their traffic to a workspace with ZDR:

<Steps>
  <Step title="Get the terms">
    If you accepted ZDR terms earlier, ask your account team whether you need to accept new ones. Then, look under **Platform Zero Data Retention terms** in the [Verification Portal](https://portal.anthropic.com/programs/platform-terms) for terms that cover your end customers’ traffic. For an organization on Claude Models on Google Cloud (Anthropic managed) or Claude Platform on AWS, [open the portal from the Claude Console](https://platform.claude.com/docs/en/manage-claude/user-profiles/check-eligibility#accept-the-terms).

    If the portal doesn’t show the terms, ask your account team whether you can offer ZDR, which terms apply, and how to accept them. If you don’t have an account team, ask the [Anthropic sales team](https://claude.com/contact-sales).

    On any cloud platform, contact your Anthropic account team before you accept, because they might need to set up access. Don’t assume that ZDR is on for that platform until they confirm it. On Amazon Bedrock, Claude Models on Google Cloud (Google managed), and Microsoft Foundry, ZDR can cover the whole account, project, or subscription.
  </Step>

  <Step title="Accept the terms">
    <Warning>
      With [Legacy ZDR](https://platform.claude.com/docs/en/manage-claude/api-and-data-retention#zero-data-retention-zdr-scope), accepting the terms in the portal turns on access, with ZDR, to the models that your terms cover. That access covers every workspace without 30-day retention in the organizations that serve your end customers. Before you accept, read [Separate eligible traffic](https://platform.claude.com/docs/en/manage-claude/user-profiles/check-eligibility#separate-eligible-traffic).
    </Warning>

    On Claude Models on Google Cloud (Google managed), accepting can also give ZDR to a whole linked project: see [Keep ZDR off a Google Cloud project](https://platform.claude.com/docs/en/manage-claude/user-profiles/check-eligibility#keep-zdr-off-a-google-cloud-project).

    Have an [admin accept the terms](https://platform.claude.com/docs/en/manage-claude/user-profiles/check-eligibility#accept-the-terms). If you offer ZDR from more than one organization, where to accept depends on whether [your organizations are linked](https://platform.claude.com/docs/en/manage-claude/user-profiles/check-eligibility#linked-organizations) in the portal:

    * **Linked:** Accept once in an organization on the Claude API. That covers every linked organization set to **Customer use**, except HIPAA-ready ones.
    * **Not linked:** Decide whether to keep them separate, because you can’t undo a link yourself. To keep them separate, accept in each one. Otherwise, [check for reasons to wait](https://platform.claude.com/docs/en/manage-claude/linked-cloud-accounts/setup#check-first), [link your organizations](https://portal.anthropic.com/linked-accounts), and accept once.
  </Step>

  <Step title="Check eligibility and move traffic">
    Follow [Check which end customers are eligible](https://platform.claude.com/docs/en/manage-claude/user-profiles/check-eligibility) to check eligibility, mark eligible end customers, and move their traffic.

    Don’t tell end customers that ZDR applies until access is on and you’ve recorded that they’re eligible, marked them, and moved their traffic.
  </Step>
</Steps>

</Where>

<Where cloud="aws_bedrock" label="Amazon Bedrock">

Set up ZDR for each AWS account that serves your end customers.

If Anthropic told you that your end customers apply to Anthropic directly, they’re eligible only after Anthropic approves them. Instead of checking eligibility yourself, [send each end customer an enrollment link and check for approval](https://platform.claude.com/docs/en/manage-claude/user-profiles/end-customer-applications#create-user-profiles).

If you already accepted the version of the terms that the Verification Portal shows, you don’t need to accept them again. AWS might also have turned on ZDR for some of your accounts. Ask your Anthropic account team which ones have it:

* **Accounts with ZDR:** You don’t need to opt in. [Check which end customers are eligible](https://platform.claude.com/docs/en/manage-claude/user-profiles/check-eligibility), and move all other traffic to an account without ZDR. Then, continue with **Check the models and set the retention mode**.
* **Other accounts:** Start with **Request access in AWS**, even if you already linked the account in the Verification Portal.

Before you start, do the following:

* **Ask your Anthropic account team:** Tell them which AWS accounts you plan to use and which of those serve Claude Fable. If an account serves Claude Fable, wait for their answer before you opt it in. Ask whether you can offer ZDR and whether terms that you accepted earlier cover it.
* **Choose the AWS accounts:** After you opt an account in, ZDR covers everything that it sends to the models in AWS’s program. The program might not include every model that your terms cover. You confirm which models it includes in **Check the models and set the retention mode**. [Use another account](https://platform.claude.com/docs/en/manage-claude/user-profiles/check-eligibility#separate-eligible-traffic) for end customers who aren’t eligible and for your company’s own usage, and don’t opt that account in to this program. If an account already serves end customers with [Enterprise Frontier Safeguards](https://platform.claude.com/docs/en/manage-claude/enterprise-frontier-safeguards/platforms-amazon-bedrock), choose a different account for ZDR.
* **Create an organization if you don’t have one:** Your company might have no Anthropic organization if it uses Claude only through Amazon Bedrock. In that case, have the admin create a free account in the [Verification Portal](https://portal.anthropic.com) before you request access. The admin selects **Company or organization**. Later, you create your user profiles in that organization.
* **Choose the Anthropic organization:** Use the organization on the Claude API that holds your user profiles, because you can’t unlink an AWS account yourself. If your user profiles are on Claude Platform on AWS, ask your Anthropic account team how to get ZDR.
* **Check for Legacy ZDR:** If that organization has [Legacy ZDR](https://platform.claude.com/docs/en/manage-claude/api-and-data-retention#zero-data-retention-zdr-scope) and also serves end customers on Claude Platform, accepting the terms turns on ZDR there too. It covers every workspace without 30-day retention. [Separate that traffic](https://platform.claude.com/docs/en/manage-claude/user-profiles/check-eligibility#separate-eligible-traffic) first.
* **Have the admin ready:** After AWS opens the Verification Portal, an [admin who can accept the terms](https://platform.claude.com/docs/en/manage-claude/user-profiles/check-eligibility#accept-the-terms) has 10 minutes to link the account in that browser. If the admin is someone else, use the AWS CLI in the first step. It gives you a link to send them.

<Steps>
  <Step title="Request access in AWS">
    Do this once for each account, not in every region, when the admin is ready. Use the AWS CLI if the admin is someone else, if the console doesn’t let you request access, or if you have many accounts.

    <Tabs>
      <Tab title="Amazon Bedrock console">
        Sign in to the AWS account that you’re setting up. In the Amazon Bedrock console, open [**Trusted access programs**](https://us-east-1.console.aws.amazon.com/bedrock-runtime/trusted-access-programs), and then:

        1. On the **Zero Data Retention for Platforms** card, click **Request access**.
        2. Click **Generate token**, copy the application token, and click **Continue to Anthropic**. AWS opens the Anthropic Verification Portal.
        3. When the portal asks for the application token, paste it and click **Continue**.

        If the page doesn’t show this program or the **Request access** button, use the AWS CLI.
      </Tab>

      <Tab title="AWS CLI">
        You need the AWS CLI 2.42.0 or later. You also need a role in the account that can run the following commands. The role must have the `sts:GetWebIdentityToken` and `sts:TagGetWebIdentityToken` permissions. Your AWS session must have at least one hour left, so use a role that allows sessions longer than an hour. For details, see [AWS’s guide to trusted access programs](https://docs.aws.amazon.com/bedrock/latest/userguide/trusted-access-programs.html).
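
        To check the version requirement first, you could use a sketch like this one. It assumes that `aws --version` prints a line that starts with `aws-cli/` and the version number. The function name is hypothetical, and it doesn’t check permissions or session length.

        ```bash
        # Hypothetical helper: succeeds when the AWS CLI is 2.42.0 or later.
        aws_cli_is_new_enough() {
          local version major minor
          # Assumption: the output starts with "aws-cli/<major>.<minor>.<patch>".
          version=$(aws --version 2>&1 | sed -n 's|^aws-cli/\([0-9][0-9.]*\).*|\1|p')
          [ -n "$version" ] || return 1  # Not installed, or unexpected output.

          major=${version%%.*}
          minor=${version#*.}
          minor=${minor%%.*}

          # Compare as numbers, so that 2.100 counts as later than 2.42.
          [ "$major" -gt 2 ] || { [ "$major" -eq 2 ] && [ "$minor" -ge 42 ]; }
        }

        aws_cli_is_new_enough || echo "Install AWS CLI 2.42.0 or later." >&2
        ```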

        1. Turn on outbound identity federation in the account, which lets AWS confirm to Anthropic that the account is yours. If AWS returns a `FeatureEnabled` error, it’s already on.

           ```bash
           aws iam enable-outbound-web-identity-federation
           ```

        2. Request access. The response includes an `applicationToken`. If AWS returns a `ResourceNotFoundException`, it doesn’t offer the program to this account. Send the AWS account ID to your Anthropic account team.

           ```bash
           aws bedrock start-trusted-access-program-account-application \
             --program-identifier anthropic-zdr-platform \
             --region us-east-1
           ```

        3. Put the token in this link, and send the link to the admin as a secret. The link works for an hour. Also send the AWS account ID, the organization to sign in to, and the instructions in the next step.

           ```text wrap
           https://portal.anthropic.com/partner-login/aws#applicationToken=<application token>
           ```
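
        If you have many accounts, you could combine these three steps, as in this minimal sketch. The function name is hypothetical. The sketch assumes that `applicationToken` is a top-level field of the response and that the error text contains `FeatureEnabled` when federation is already on.

        ```bash
        # Hypothetical helper: prints the link to send to the admin.
        request_zdr_link() {
          local output token

          # Step 1: turn on outbound identity federation.
          if ! output=$(aws iam enable-outbound-web-identity-federation 2>&1); then
            case "$output" in
              *FeatureEnabled*) ;;  # Already on, so continue.
              *) printf '%s\n' "$output" >&2; return 1 ;;
            esac
          fi

          # Step 2: request access.
          # Assumption: applicationToken is a top-level field of the response.
          token=$(aws bedrock start-trusted-access-program-account-application \
            --program-identifier anthropic-zdr-platform \
            --region us-east-1 \
            --query applicationToken --output text) || return 1

          # With --output text, a missing field prints as "None".
          if [ -z "$token" ] || [ "$token" = "None" ]; then
            echo "The response has no applicationToken." >&2
            return 1
          fi

          # Step 3: build the link. Treat the output as a secret.
          printf 'https://portal.anthropic.com/partner-login/aws#applicationToken=%s\n' "$token"
        }
        ```

        For example, run `AWS_PROFILE=zdr-account request_zdr_link`, where `zdr-account` is a hypothetical profile for the account. Run it only when the admin is ready, and keep the output out of shared logs.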
      </Tab>
    </Tabs>
  </Step>

  <Step title="Link the account and accept the terms">
    After the Verification Portal opens, the admin does the following within 10 minutes:

    1. Sign in to the organization that you chose, even if the browser is already signed in.
    2. Link the AWS account, even if it’s already linked to this organization. If the portal asks what the account is used for, choose **Customer use**.
    3. Accept the **Platform Zero Data Retention terms**. If your company has already accepted them, linking the account is enough.

    If something goes wrong, find your case:

    * **The 10 minutes ran out:** Request access in AWS again.
    * **The account is linked to another organization:** If that organization holds your user profiles, request access in AWS again and sign in to it. Otherwise, contact your Anthropic account team.
    * **The portal doesn’t show the terms:** Contact your Anthropic account team.
  </Step>

  <Step title="Check and mark your end customers">
    Follow [Check which end customers are eligible](https://platform.claude.com/docs/en/manage-claude/user-profiles/check-eligibility) to get the list and mark each eligible end customer. Then, move all other traffic out of the account.
  </Step>

  <Step title="Opt in">
    Opt in only after all traffic that isn’t eligible has left the account. First, wait until Anthropic approves the AWS account. The approval applies to your AWS account, not to your end customers. It can take a few minutes after you accept the terms. If it takes more than an hour, contact your Anthropic account team.

    <Tabs>
      <Tab title="Amazon Bedrock console">
        In the same AWS account, go back to [**Trusted access programs**](https://us-east-1.console.aws.amazon.com/bedrock-runtime/trusted-access-programs). Once Anthropic approves the account, the card shows **Opt in**. Click it, and click **Opt in** again to confirm. If the page doesn’t show the button, use the AWS CLI.
      </Tab>

      <Tab title="AWS CLI">
        1. Check that the status is `eligible`:

           ```bash
           aws bedrock get-trusted-access-program \
             --program-identifier anthropic-zdr-platform \
             --region us-east-1
           ```

        2. Opt in. The account is opted in when the status is `enabled`:

           ```bash
           aws bedrock put-trusted-access-program-account-enrollment \
             --program-identifier anthropic-zdr-platform \
             --opt-in enabled \
             --region us-east-1
           ```
      </Tab>
    </Tabs>
  </Step>

  <Step title="Check the models and set the retention mode">
    Do this in each AWS region that you use, and only in accounts that have ZDR. If you set up the account or a project for [Enterprise Frontier Safeguards](https://platform.claude.com/docs/en/manage-claude/enterprise-frontier-safeguards/platforms-amazon-bedrock), ask your Anthropic account team before you change its mode.

    In this step, you set the account’s retention mode to `none`, so that Amazon Bedrock blocks any model that would store requests or responses. Check your models first:

    * **If the account or project serves Claude Fable:** Don’t change the mode, because `none` can block Claude Fable. Contact your Anthropic account team instead.

    * **For every other model that you use:** Send the request under “Check a model’s effective mode and allowed modes” in [AWS’s data retention guide](https://docs.aws.amazon.com/bedrock/latest/userguide/data-retention.html). Only the `bedrock-mantle` endpoint has this request.

      * If `allowed_modes` includes `none`, your account can use the model with ZDR. If it doesn’t, don’t change the mode, and contact your Anthropic account team.
      * If the request doesn’t find the model, Amazon Bedrock might offer it only on the `bedrock-runtime` endpoint. You test it after you set the mode.
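
    To apply the `allowed_modes` check to a saved response, you could use a sketch like this one. It assumes that the response is JSON for one model and that `allowed_modes` is an array of strings. The function name and the `example_mode` value are hypothetical.

    ```bash
    # Hypothetical helper: reads one model's response on stdin and
    # succeeds when "none" appears inside the allowed_modes array.
    # Assumption: allowed_modes is a JSON array of strings.
    allows_none() {
      tr -d ' \t\r\n' | grep -Eq '"allowed_modes":\[[^]]*"none"'
    }

    # Made-up sample input: "example_mode" is a placeholder, not a real mode.
    if printf '%s' '{"allowed_modes": ["example_mode", "none"]}' | allows_none; then
      echo "ZDR is allowed for this model."
    else
      echo "Don't change the mode. Contact your Anthropic account team."
    fi
    ```

    The pattern stops at the closing bracket, so a `none` value in another field doesn’t count.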

    Then, set the mode:

    1. Note the current mode, so that you can restore it if you need to. On `bedrock-runtime`, this command shows it:

       ```bash
       # Repeat for each region that you use, replacing us-east-1.
       aws bedrock get-account-data-retention --region us-east-1
       ```

    2. Set the mode to `none`. Each endpoint has its own setting:

       * **`bedrock-runtime`:**

         ```bash
         # Repeat for each region that you use, replacing us-east-1.
         aws bedrock put-account-data-retention --mode none --region us-east-1
         ```

       * **`bedrock-mantle`:** Send the request under “Set account-wide data retention in a specific Region” in the same guide, with the mode `none`. A mode that you set on a project overrides the account’s mode, so change each project that has its own.

    3. Send a test request to each model that the `allowed_modes` check didn’t find. If Amazon Bedrock returns a response, your account can use the model with ZDR. If it returns a `ValidationException` about the retention mode, restore the earlier mode and contact your Anthropic account team.
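
    For `bedrock-runtime`, steps 1 and 2 can be repeated across regions with a minimal sketch like this one. The function name, the account label, and the backup file names are hypothetical. It saves the raw output of the first command and doesn’t change `bedrock-mantle` or project settings.

    ```bash
    # Hypothetical helper. Usage: set_mode_none <account label> <region>...
    set_mode_none() {
      local label region backup current
      label=$1
      shift
      for region in "$@"; do
        backup="retention-before-$label-$region.txt"  # Hypothetical file name.

        # Keep the first backup, so that a rerun doesn't overwrite the earlier mode.
        if [ ! -e "$backup" ]; then
          current=$(aws bedrock get-account-data-retention --region "$region") || return 1
          printf '%s\n' "$current" > "$backup" || return 1
        fi

        # Change the mode only after the earlier one is saved.
        aws bedrock put-account-data-retention --mode none --region "$region" || return 1
      done
    }
    ```

    For example, after you check your models, run `set_mode_none zdr-account us-east-1` with credentials for that account. To restore a region, pass the mode from its backup file to `--mode`.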
  </Step>

  <Step title="Confirm access and send traffic">
    Ask your Anthropic account team to confirm that ZDR is on. Then, move the traffic of eligible end customers to the account, with each one’s [user profile ID in the request body](https://platform.claude.com/docs/en/manage-claude/user-profiles/platforms#send-the-id-on-amazon-bedrock). Don’t tell end customers that ZDR applies until you’ve done both.
  </Step>
</Steps>

</Where>

## Considerations

Keep these points about user profiles in mind:

* **What ZDR doesn’t cover:** ZDR doesn’t cover the user profiles themselves. For what Anthropic does with them, see [What a user profile contains and how Anthropic uses it](https://platform.claude.com/docs/en/manage-claude/user-profiles/how-user-profiles-work#what-a-profile-contains-and-how-anthropic-uses-it).
* **What doesn’t need the terms:** You can create user profiles and send their IDs without the terms.
* **End customers who aren’t eligible:** To find out whether their requests need a user profile ID, see [when to use user profiles](https://platform.claude.com/docs/en/manage-claude/user-profiles/how-user-profiles-work#when-to-use-it).

## Related topics

<CardGroup cols={2}>
  <Card title="Check which end customers are eligible" href="https://platform.claude.com/docs/en/manage-claude/user-profiles/check-eligibility">
    Check eligibility, separate traffic, and mark eligible end customers.
  </Card>

  <Card title="Use user profiles on a cloud platform" href="https://platform.claude.com/docs/en/manage-claude/user-profiles/platforms">
    Find where to create user profiles, what to link, and where the ID goes.
  </Card>
</CardGroup>