---
title: Promptable and non-promptable offerings
url: https://platform.claude.com/docs/en/manage-claude/user-profiles/promptable-offerings
description: Classify an offering as promptable or non-promptable before you serve end customers with Enterprise Frontier Safeguards or zero data retention.
---

A promptable offering lets your own customers (“end customers”) give Claude open-ended instructions and get open-ended output. A non-promptable offering reliably limits the instructions, the output, or both. The difference determines which end customers each offering can serve. For example, suppose you offer [Enterprise Frontier Safeguards (EFS)](https://platform.claude.com/docs/en/manage-claude/enterprise-frontier-safeguards/overview) on Claude Platform through a coding assistant and a fraud check. With EFS, the promptable coding assistant can serve only [eligible end customers](https://platform.claude.com/docs/en/manage-claude/enterprise-frontier-safeguards/platforms#confirm-eligibility), while the non-promptable fraud check can serve others too.

## When promptable offerings affect you

The difference between promptable and non-promptable offerings matters when you offer your end customers EFS or, on [certain models](https://platform.claude.com/docs/en/manage-claude/api-and-data-retention#model-specific-data-retention-requirements), zero data retention (ZDR). It matters most if you:

* Want to serve end customers who aren’t eligible for EFS or ZDR
* Have a product that uses Claude in more than one way, such as a recap and a chat
* Plan to change what end customers can enter or see

## How promptable offerings work

In a promptable offering, end customers have something close to general API access to Claude and decide what it’s used for. That’s why each of them has to be [eligible for EFS](https://platform.claude.com/docs/en/manage-claude/enterprise-frontier-safeguards/platforms#confirm-eligibility) when you first serve them with EFS. The same rule applies to [eligibility for ZDR](https://platform.claude.com/docs/en/manage-claude/user-profiles/check-eligibility). You can still serve end customers who aren’t eligible by using standard data retention and human review, as described in [Covered models](https://support.claude.com/en/articles/15425695-covered-models).

In a non-promptable offering, your product determines what Claude can be used for. Who has to be eligible depends on what you offer and where:

* **EFS on Claude Platform:** You can serve all of the offering’s end customers. Only those who [store their own safety data](https://platform.claude.com/docs/en/manage-claude/enterprise-frontier-safeguards/platforms-customer-bucket) and [review their own Safety Cases](https://platform.claude.com/docs/en/manage-claude/enterprise-frontier-safeguards/flagged-cases) have to be eligible.
* **EFS on a cloud platform, including Claude Platform on AWS:** Start with the [requirements for each kind of offering](https://platform.claude.com/docs/en/manage-claude/user-profiles/promptable-offerings/requirements).
* **ZDR:** Ask your account team [how the eligibility check applies](https://platform.claude.com/docs/en/manage-claude/user-profiles/check-eligibility#if-your-end-users-cant-prompt-the-model).
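
The rules above can be sketched as a small decision function. All names here (`Program`, `Eligibility`, `eligibility_rule`, and its parameters) are hypothetical and aren’t part of any Anthropic API. The sketch assumes that, for EFS on Claude Platform, both conditions (storing safety data and reviewing Safety Cases) must hold before eligibility is required.

```python
from enum import Enum


# Hypothetical names for illustration; not an Anthropic API.
class Program(Enum):
    EFS_CLAUDE_PLATFORM = "efs_claude_platform"
    EFS_CLOUD_PLATFORM = "efs_cloud_platform"  # includes Claude Platform on AWS
    ZDR = "zdr"


class Eligibility(Enum):
    REQUIRED = "required"
    NOT_REQUIRED = "not_required"
    LOOK_UP = "look_up"  # see the requirements page or ask your account team


def eligibility_rule(
    program: Program,
    promptable: bool,
    stores_own_safety_data: bool = False,
    reviews_own_safety_cases: bool = False,
) -> Eligibility:
    """Return whether one end customer has to be eligible."""
    # Promptable offering: every end customer has to be eligible.
    if promptable:
        return Eligibility.REQUIRED
    # Non-promptable, EFS on Claude Platform. Assumption: both conditions must hold.
    if program is Program.EFS_CLAUDE_PLATFORM:
        if stores_own_safety_data and reviews_own_safety_cases:
            return Eligibility.REQUIRED
        return Eligibility.NOT_REQUIRED
    # Non-promptable with EFS on a cloud platform, or with ZDR: not decided here.
    return Eligibility.LOOK_UP
```

The `LOOK_UP` result keeps the function from guessing in the two cases where the answer comes from the requirements page or your account team.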

![Four offerings, and whether each one limits the instructions to Claude, the output from Claude, or both](https://platform.claude.com/docs/images/promptable-offerings-limits.svg)

In each offering, instructions go to Claude and output comes back. The coding assistant is promptable: people ask for anything and get the code Claude writes. The other three offerings are non-promptable:

* **Meeting recap:** Limits the instructions. You write them, and people get a summary.
* **Shopping assistant:** Limits the output. People ask in their own words and get only your listings.
* **Fraud check:** Limits both. People make a purchase and see “approved” or “declined.”
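
As a rough illustration of limiting both sides, a fraud check might look like the following sketch. The `ask_model` parameter is a hypothetical stand-in for your own call to Claude, and the category list, prompt wording, and choice to decline on unexpected output are assumptions.

```python
import json
from typing import Callable

# Only you write the instructions (hypothetical wording).
INSTRUCTIONS = (
    "Decide whether this purchase looks fraudulent. "
    "Reply with exactly one word: approved or declined."
)
CATEGORIES = {"groceries", "travel", "electronics"}  # assumed fixed options
VERDICTS = {"approved", "declined"}


def fraud_check(amount_cents: int, category: str,
                ask_model: Callable[[str], str]) -> str:
    """Return 'approved' or 'declined'. `ask_model` is a hypothetical model call."""
    # Limit the instructions: accept only an integer and a known category.
    if type(amount_cents) is not int or category not in CATEGORIES:
        raise ValueError("unsupported purchase fields")
    purchase = json.dumps({"amount_cents": amount_cents, "category": category})
    reply = ask_model(f"{INSTRUCTIONS}\n{purchase}").strip().lower()
    # Limit the output: any other reply is discarded. Assumption: decline by default.
    return reply if reply in VERDICTS else "declined"


# Stubbed model replies stand in for real calls.
print(fraud_check(4200, "travel", lambda prompt: "Approved"))      # approved
print(fraud_check(4200, "travel", lambda prompt: "Some essay"))    # declined
```

In this design, no free text from the end customer reaches the prompt, and the end customer sees only one of two fixed words.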

An offering’s classification sets which end customers you can serve and how many [user profiles](https://platform.claude.com/docs/en/manage-claude/user-profiles) you need. [Requirements for promptable and non-promptable offerings](https://platform.claude.com/docs/en/manage-claude/user-profiles/promptable-offerings/requirements) has the rules for EFS.

## Classify an offering

Classify each offering in a product separately. If a product has a fixed recap and an open chat, the chat is promptable even though the recap isn’t.

To find out whether an offering is promptable, ask two questions about what an end customer can do in it:

<Steps>
  <Step title="Can they tell Claude what to do in their own words?">
    * **Yes, instructions are open-ended:** They can type their own requests, even if your product adds a system prompt.
    * **No, instructions are limited:** They click a button, pick an option, or supply content, and only you write the instructions.
  </Step>

  <Step title="Can they get back whatever they ask for?">
    * **Yes, output is open-ended:** They can get Claude to produce almost anything, such as code, essays, or a video of any scene.
    * **No, output is limited:** They get only what your product allows, such as listings from your catalog or answers about their own bookings.
  </Step>
</Steps>

The two answers give the offering’s classification:

* **Yes to both:** The offering is promptable.
* **No to one or both:** The offering is non-promptable. A “no” counts only if your product enforces it.
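
One way to express this rule is the minimal sketch below, which records each answer along with whether the limit is enforced. The `Limit` enum, the `is_promptable` function, and the sample product are hypothetical names for illustration.

```python
from enum import Enum


# Hypothetical names for illustration; not an Anthropic API.
class Limit(Enum):
    NONE = "none"              # answer is "yes": open-ended
    UNENFORCED = "unenforced"  # answer is "no", but the product doesn't enforce it
    ENFORCED = "enforced"      # answer is "no", and the product enforces it


def is_promptable(instructions: Limit, output: Limit) -> bool:
    """Promptable unless at least one side has an enforced limit."""
    return instructions is not Limit.ENFORCED and output is not Limit.ENFORCED


# One product, two offerings, each classified separately as (instructions, output).
product = {
    "recap": (Limit.ENFORCED, Limit.NONE),
    "chat": (Limit.NONE, Limit.NONE),
}
for name, (instructions, output) in product.items():
    label = "promptable" if is_promptable(instructions, output) else "non-promptable"
    print(name, label)
# recap non-promptable
# chat promptable
```

`UNENFORCED` gives the same result as `NONE`, because a limit your product doesn’t enforce doesn’t count as a “no.”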

A system prompt alone isn’t enough to enforce a limit. Your product needs [guardrails that make an offering non-promptable](https://platform.claude.com/docs/en/manage-claude/user-profiles/promptable-offerings/guardrails).
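
The following sketch shows one possible way to enforce an output limit in code, using an allowlist of catalog IDs for a shopping assistant. The catalog, the prompt wording, and `ask_model` (a stand-in for your own call to Claude) are hypothetical, and the allowlist is one example technique rather than the full set of guardrails.

```python
import json
from typing import Callable

# Hypothetical catalog data.
CATALOG = {
    "sku-1": "Trail running shoes",
    "sku-2": "Rain jacket",
}


def search_listings(query: str, ask_model: Callable[[str], str]) -> list[str]:
    """Return catalog listings only. `ask_model` is a hypothetical model call."""
    # The prompt asks for IDs, but asking doesn't guarantee the reply's format.
    prompt = (
        f"Catalog: {json.dumps(CATALOG)}\n"
        "Reply with a JSON array of matching catalog IDs.\n"
        f"Shopper request: {query}"
    )
    try:
        ids = json.loads(ask_model(prompt))
    except json.JSONDecodeError:
        return []  # not JSON, so nothing is shown
    if not isinstance(ids, list):
        return []
    # The enforcement step: keep known IDs, drop duplicates, show your own text.
    known = dict.fromkeys(i for i in ids if isinstance(i, str) and i in CATALOG)
    return [CATALOG[i] for i in known]


# A stubbed reply with one real ID and one piece of free text.
print(search_listings("shoes", lambda prompt: '["sku-1", "a poem"]'))
# ['Trail running shoes']
```

The shopper still asks in their own words, but Claude’s reply only selects from your listings and is never displayed as written.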

An assistant that covers only one field, such as legal research, is still promptable if end customers can ask in their own words and get Claude’s answers as written.

If you aren’t sure, contact your Anthropic account team before you go live. Describe what end customers can enter, what they see, and how you enforce the limit. Until you have an answer, treat the offering as promptable.
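
If you track offerings in code, you could keep those three descriptions together and build in the default, as in this minimal sketch. The `OfferingReview` record, its fields, and the sample values are hypothetical.

```python
from dataclasses import dataclass
from typing import Optional


# Hypothetical internal record; not an Anthropic API.
@dataclass
class OfferingReview:
    name: str
    can_enter: str    # what end customers can enter
    can_see: str      # what end customers see
    enforcement: str  # how you enforce the limit
    promptable: Optional[bool] = None  # None until you have an answer

    def treat_as_promptable(self) -> bool:
        # Only an explicit "non-promptable" answer turns the default off.
        return self.promptable is not False


review = OfferingReview(
    name="booking helper",
    can_enter="free-text questions",
    can_see="answers about their own bookings",
    enforcement="replies are built from booking records",
)
print(review.treat_as_promptable())  # True
```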

## Considerations

* **Product changes:** Classify an offering again before you make any of these changes:

  * Add a chat box, a custom instructions field, or an API
  * Show Claude’s output where you used to show only your own data
  * Let people edit or extend a result by prompting
  * Accept a new kind of content, such as links or file uploads

* **Usage Policy:** The [Usage Policy](https://www.anthropic.com/legal/aup) applies to every offering, promptable or not.
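
The product changes listed above could be turned into a pre-release check that compares the current offering with the planned one. This is a sketch: the `Surface` record, its fields, and `reclassify_reasons` are hypothetical, and it assumes you keep these fields up to date yourself.

```python
from dataclasses import dataclass


# Hypothetical description of what end customers can enter and see.
@dataclass(frozen=True)
class Surface:
    prompt_inputs: frozenset[str] = frozenset()  # chat box, custom instructions, API
    shows_claude_output: bool = False
    edit_by_prompting: bool = False
    content_types: frozenset[str] = frozenset()  # for example, links or file uploads


def reclassify_reasons(current: Surface, planned: Surface) -> list[str]:
    """List the planned changes that call for classifying the offering again."""
    reasons = []
    # Set difference finds inputs that exist only in the planned version.
    for item in sorted(planned.prompt_inputs - current.prompt_inputs):
        reasons.append(f"adds input: {item}")
    if planned.shows_claude_output and not current.shows_claude_output:
        reasons.append("starts showing Claude's output")
    if planned.edit_by_prompting and not current.edit_by_prompting:
        reasons.append("allows editing or extending by prompting")
    for item in sorted(planned.content_types - current.content_types):
        reasons.append(f"accepts new content: {item}")
    return reasons


current = Surface(shows_claude_output=True, content_types=frozenset({"transcript"}))
planned = Surface(
    prompt_inputs=frozenset({"chat box"}),
    shows_claude_output=True,
    content_types=frozenset({"transcript", "links"}),
)
print(reclassify_reasons(current, planned))
# ['adds input: chat box', 'accepts new content: links']
```

A non-empty result means you should classify the offering again. It doesn’t tell you the new classification.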

## Reference

<CardGroup cols={2}>
  <Card title="Examples of promptable and non-promptable offerings" icon="table" href="https://platform.claude.com/docs/en/manage-claude/user-profiles/promptable-offerings/examples">
    Typical offerings of each kind.
  </Card>

  <Card title="Guardrails that make an offering non-promptable" icon="shield" href="https://platform.claude.com/docs/en/manage-claude/user-profiles/promptable-offerings/guardrails">
    Enforce the limits of a non-promptable offering.
  </Card>
</CardGroup>

## Related topics

<CardGroup cols={2}>
  <Card title="Requirements for promptable and non-promptable offerings" icon="list" href="https://platform.claude.com/docs/en/manage-claude/user-profiles/promptable-offerings/requirements">
    What each classification requires.
  </Card>
</CardGroup>