---
title: Requirements for promptable and non-promptable offerings
url: https://platform.claude.com/docs/en/manage-claude/user-profiles/promptable-offerings/requirements
description: Which end customers each kind of offering can serve, how many user profiles each kind needs, and the organization rule that applies to both.
---

These requirements apply when you offer [Enterprise Frontier Safeguards (EFS)](https://platform.claude.com/docs/en/manage-claude/enterprise-frontier-safeguards/overview) to your own customers (“end customers”). Most depend on whether an offering is promptable, as [Promptable and non-promptable offerings](https://platform.claude.com/docs/en/manage-claude/user-profiles/promptable-offerings) explains. For zero data retention (ZDR), start with [Check which end customers are eligible](https://platform.claude.com/docs/en/manage-claude/user-profiles/check-eligibility) instead.

For a non-promptable offering on a [cloud platform](https://platform.claude.com/docs/en/manage-claude/user-profiles/platforms), including Claude Platform on AWS, ask your account team which requirements apply before you create any user profiles. [EFS availability](https://platform.claude.com/docs/en/manage-claude/enterprise-frontier-safeguards/platforms#availability) says where to start on your platform.

## End customers you can serve

For each offering, the classification sets which end customers you can serve with EFS:

* **Promptable:** You can serve only [eligible end customers](https://platform.claude.com/docs/en/manage-claude/enterprise-frontier-safeguards/platforms#confirm-eligibility). Each end customer must be eligible when you first serve them.
* **Non-promptable:** On Claude Platform, you can serve all of the offering’s end customers. Only those who [store their own safety data](https://platform.claude.com/docs/en/manage-claude/enterprise-frontier-safeguards/platforms-customer-bucket) and [review their own Safety Cases](https://platform.claude.com/docs/en/manage-claude/enterprise-frontier-safeguards/flagged-cases) must be eligible.

You can still serve a promptable offering’s [other end customers](https://platform.claude.com/docs/en/manage-claude/enterprise-frontier-safeguards/platforms#other-customers) outside EFS, with standard data retention and human review, as described in [Covered models](https://support.claude.com/en/articles/15425695-covered-models).
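
The rules above can be sketched as a check in your own onboarding code. This is a minimal sketch for Claude Platform only. `EndCustomer`, its fields, and both functions are hypothetical names, not part of any Claude API. It assumes that you have already confirmed eligibility, and it reads the non-promptable rule as applying to end customers who do both things: store their own safety data and review their own Safety Cases.

```python
from dataclasses import dataclass


# Hypothetical record kept in your own system, not a Claude API type.
@dataclass(frozen=True)
class EndCustomer:
    eligible: bool  # Result of your own eligibility confirmation.
    stores_own_safety_data: bool = False
    reviews_own_safety_cases: bool = False


def must_be_eligible(promptable: bool, customer: EndCustomer) -> bool:
    """Return True if EFS requires this end customer to be eligible."""
    if promptable:
        return True
    # Assumption: the rule applies only when both conditions hold.
    return customer.stores_own_safety_data and customer.reviews_own_safety_cases


def can_serve_with_efs(promptable: bool, customer: EndCustomer) -> bool:
    """Return True if the offering can serve this end customer with EFS."""
    return customer.eligible or not must_be_eligible(promptable, customer)


not_eligible = EndCustomer(eligible=False)
print(can_serve_with_efs(True, not_eligible))   # False
print(can_serve_with_efs(False, not_eligible))  # True
```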

## User profiles

For each offering, the classification sets how many [user profiles](https://platform.claude.com/docs/en/manage-claude/user-profiles) you need:

* **Promptable:** Use a single user profile for each end customer, or [two if they serve Claude to their own customers](https://platform.claude.com/docs/en/manage-claude/enterprise-frontier-safeguards/platforms-eligibility-rules#customers-who-serve-claude).
* **Non-promptable:** On Claude Platform, [one user profile](https://platform.claude.com/docs/en/manage-claude/enterprise-frontier-safeguards/platforms-whole-application) marked as non-promptable can cover all of the offering’s end customers except those who [must be eligible](https://platform.claude.com/docs/en/manage-claude/user-profiles/promptable-offerings/requirements#end-customers). Create a separate user profile for each of those.
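
To estimate how many user profiles one offering needs, you can count them as in this minimal sketch for Claude Platform. `Customer`, its fields, and `minimum_profiles` are hypothetical names. The sketch assumes that the list holds only the end customers you serve with EFS, and that each end customer of a non-promptable offering who must be eligible needs exactly one separate user profile.

```python
from dataclasses import dataclass
from typing import List


# Hypothetical record kept in your own system, not a Claude API type.
@dataclass(frozen=True)
class Customer:
    serves_claude_to_own_customers: bool = False
    must_be_eligible: bool = False


def minimum_profiles(promptable: bool, customers: List[Customer]) -> int:
    """Return the fewest user profiles that one offering needs."""
    if promptable:
        # One each, or two for those who serve Claude to their own customers.
        return sum(2 if c.serves_claude_to_own_customers else 1 for c in customers)

    # Assumption: one separate user profile each for those who must be eligible.
    separate = sum(1 for c in customers if c.must_be_eligible)
    # One shared user profile covers the rest, if anyone remains.
    shared = 1 if separate < len(customers) else 0
    return separate + shared


promptable_customers = [Customer(), Customer(), Customer(serves_claude_to_own_customers=True)]
print(minimum_profiles(True, promptable_customers))  # 4

non_promptable_customers = [Customer()] * 3 + [Customer(must_be_eligible=True)] * 2
print(minimum_profiles(False, non_promptable_customers))  # 3
```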

A [restriction or ban](https://platform.claude.com/docs/en/manage-claude/user-profiles/how-user-profiles-work) on a shared user profile affects every end customer it covers. Don’t send a promptable offering’s traffic under a shared user profile, even if one product has both kinds of offering.
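
One way to keep promptable traffic off a shared user profile is to pick the user profile in a single place and fail when an end customer has none of their own. This is a minimal sketch: the function, its parameters, and the ID values are hypothetical. It assumes that `own_profiles` maps end customers to their user profiles for one offering, and it leaves out end customers who need two user profiles.

```python
from typing import Dict


# Hypothetical helper, not a Claude API call.
def profile_for_request(
    customer_id: str,
    promptable: bool,
    must_be_eligible: bool,
    own_profiles: Dict[str, str],
    shared_profile_id: str,
) -> str:
    """Return the ID of the user profile to attribute a request to."""
    if promptable or must_be_eligible:
        profile_id = own_profiles.get(customer_id)
        if profile_id is None:
            # Fail instead of falling back to the shared user profile.
            raise LookupError(f"no user profile for end customer {customer_id}")
        return profile_id
    return shared_profile_id


# Placeholder IDs for illustration only.
own = {"customer-a": "profile-a"}
print(profile_for_request("customer-a", True, False, own, "profile-shared"))   # profile-a
print(profile_for_request("customer-b", False, False, own, "profile-shared"))  # profile-shared
```

Raising an error makes a missing user profile visible right away, whereas a silent fallback would send that traffic under the shared user profile.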

Avoid changing an end customer’s user profile. If you must change it, do so no more than once in any 30-day period.
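
Because the limit applies to any 30-day period, not to a calendar month, comparing against the most recent change is enough. This is a minimal sketch, assuming that you record the time of each change yourself. `can_change_profile` is a hypothetical name, and treating a gap of exactly 30 days as too soon is a cautious assumption.

```python
from datetime import datetime, timedelta, timezone
from typing import Optional

CHANGE_WINDOW = timedelta(days=30)


# Hypothetical helper, not a Claude API call.
def can_change_profile(last_change: Optional[datetime], now: datetime) -> bool:
    """Return True if a change now keeps to one change in any 30-day period."""
    if last_change is None:
        return True  # No earlier change is on record.
    # Assumption: a gap of exactly 30 days still counts as inside the period.
    return now - last_change > CHANGE_WINDOW


last = datetime(2025, 1, 20, tzinfo=timezone.utc)
print(can_change_profile(last, datetime(2025, 2, 5, tzinfo=timezone.utc)))  # False (16 days)
print(can_change_profile(last, datetime(2025, 3, 1, tzinfo=timezone.utc)))  # True (40 days)
```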

[Create user profiles and attribute requests](https://platform.claude.com/docs/en/manage-claude/user-profiles/attribute-requests) shows how to send a user profile’s ID on each request.

## Organization

Use an external organization to serve all of your end customers. Keep it separate from the organization that you use internally. Promptable and non-promptable offerings can share the external organization.

On the following platforms, serve your end customers from a separate project or account instead of an external organization. Both kinds of offering can share that project or account:

* **Claude Models on Google Cloud (Google managed):** A separate project
* **Amazon Bedrock:** A separate account

[Use user profiles on a cloud platform](https://platform.claude.com/docs/en/manage-claude/user-profiles/platforms) covers where to create user profiles on these platforms.
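
You can catch a mix-up between internal and end customer traffic with a check on your deployment settings. This is a minimal sketch: the platform keys, function names, and ID values are hypothetical. It assumes that a separate project or account means separate from the one you use internally.

```python
# Hypothetical platform keys, mapped to what must be kept separate.
SEPARATE_UNIT = {
    "google-cloud-google-managed": "project",
    "amazon-bedrock": "account",
}


def separate_unit(platform: str) -> str:
    """Return what must be separate; the default is the organization."""
    return SEPARATE_UNIT.get(platform, "organization")


def check_separation(platform: str, internal_id: str, external_id: str) -> None:
    """Raise ValueError if internal and end customer traffic share one unit."""
    # Assumption: "separate" means different from the unit used internally.
    if internal_id == external_id:
        unit = separate_unit(platform)
        raise ValueError(f"serve end customers from a separate {unit}")


print(separate_unit("amazon-bedrock"))   # account
print(separate_unit("claude-platform"))  # organization

# Placeholder IDs; they differ, so the check passes without raising.
check_separation("amazon-bedrock", "internal-id", "external-id")
```

The check takes no offering kind as input, because promptable and non-promptable offerings can share the same external organization, project, or account.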

## Reference

<CardGroup cols={2}>
  <Card title="Examples of promptable and non-promptable offerings" icon="table" href="https://platform.claude.com/docs/en/manage-claude/user-profiles/promptable-offerings/examples">
    Typical offerings of each kind.
  </Card>

  <Card title="Guardrails that make an offering non-promptable" icon="shield" href="https://platform.claude.com/docs/en/manage-claude/user-profiles/promptable-offerings/guardrails">
    Enforce the limits of a non-promptable offering.
  </Card>
</CardGroup>