---
title: Use user profiles on a cloud platform
url: https://platform.claude.com/docs/en/manage-claude/user-profiles/platforms
description: Where to create user profiles, what to link first, and how to send a user profile ID on each cloud platform that offers Claude.
---

If you use Claude through a cloud platform, how you set up user profiles depends on that platform. The platform determines which organization holds your user profiles, what you link to that organization first, and where each request carries a user profile’s ID. For what user profiles do and whether you need them, see [How user profiles work](https://platform.claude.com/docs/en/manage-claude/user-profiles/how-user-profiles-work). For who gets a user profile and how to create one, see [Create user profiles and attribute requests](https://platform.claude.com/docs/en/manage-claude/user-profiles/attribute-requests).

To have Claude Code add user profiles to your code, see the `/claude-api user-profiles` subcommand in [Create user profiles and attribute requests](https://platform.claude.com/docs/en/manage-claude/user-profiles/attribute-requests). The code it writes puts each user profile ID where this page says, but the subcommand doesn’t link accounts, projects, or organizations for you.

## Which organization holds your user profiles

On Amazon Bedrock, Claude Models on Google Cloud (Google managed), and Microsoft Foundry, you create user profiles in an Anthropic organization on another platform, usually the Claude API. You use that organization’s credentials only to manage user profiles. Your requests to Claude still use your cloud platform’s credentials. Each platform’s section says which organizations can hold your user profiles.

If you use one of these three platforms and also serve end customers on the Claude API, create every user profile in the Claude API organization that serves those end customers. Each end customer then has one user profile and one ID across the Claude API and these platforms. Don’t create user profiles in a new organization for each platform, or in a separate organization that you keep for your own usage.

On Claude Models on Google Cloud (Google managed) and Amazon Bedrock, either [access type](https://platform.claude.com/docs/en/manage-claude/user-profiles/attribute-requests#decide-who-gets-a-profile) works: `application` or `passthrough`.

Pick the organization carefully before you link anything to it, because you can’t unlink an account or project yourself. For the limits on links, see [If you need to move or add a link](https://platform.claude.com/docs/en/manage-claude/user-profiles/platforms#if-you-need-to-move-or-add-a-link).

If you offer end customers zero data retention (ZDR), [plan how to separate traffic](https://platform.claude.com/docs/en/manage-claude/user-profiles/check-eligibility#separate-eligible-traffic) with your Anthropic account team before you link anything.
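Because you can’t undo a link yourself, it can help to work out the candidate organizations before you link anything. The following is a minimal sketch of that choice for these three platforms, based on the options each platform’s section lists. The string labels, `PROFILE_HOMES`, and `candidate_homes` are hypothetical names for illustration, not identifiers from any API.

```python
# Hypothetical labels: where each platform lets you create user profiles.
PROFILE_HOMES = {
    "bedrock": {"claude_api", "claude_platform_on_aws"},
    "google_managed": {"claude_api", "claude_platform_on_aws"},
    "foundry": {"claude_api"},
}


def candidate_homes(platforms: list[str], serves_on_claude_api: bool) -> set[str]:
    """Return the platforms whose organization could hold every user profile."""
    if not platforms:
        raise ValueError("List at least one platform")
    if serves_on_claude_api:
        # Reuse the organization that already serves end customers there.
        return {"claude_api"}
    # One organization has to work for every platform you send requests to.
    return set.intersection(*(PROFILE_HOMES[name] for name in platforms))


print(candidate_homes(["bedrock", "foundry"], serves_on_claude_api=False))
```

Adding Microsoft Foundry to the list narrows the result to the Claude API, because the sketch keeps only the options that every listed platform supports.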

## If you use Amazon Bedrock

* **Where you create user profiles:** In an organization on the Claude API, unless you [create them on Claude Platform on AWS instead](https://platform.claude.com/docs/en/manage-claude/user-profiles/platforms#if-you-create-profiles-on-claude-platform-on-aws).
* **What you link first:** Each AWS account that sends user profile IDs to Amazon Bedrock. Link each one to the organization that creates your user profiles:
  * If you want [Enterprise Frontier Safeguards](https://platform.claude.com/docs/en/manage-claude/enterprise-frontier-safeguards/overview) or ZDR for an account, always start its link from AWS. Ask your Anthropic account team how. For ZDR, see [Set up ZDR for your end customers](https://platform.claude.com/docs/en/manage-claude/user-profiles/offer-zero-data-retention?cloud=aws_bedrock#set-up-zdr).
  * For any other account, [link it from the Verification Portal](https://platform.claude.com/docs/en/manage-claude/user-profiles-verification-portal#link-an-aws-account-or-google-cloud-project). Then, tell your account team which accounts you linked.
* **Where the ID goes:** [In the request body](https://platform.claude.com/docs/en/manage-claude/user-profiles/platforms#send-the-id-on-amazon-bedrock), on the [requests that can carry it](https://platform.claude.com/docs/en/manage-claude/user-profiles/platforms#amazon-bedrock-models).

### Requests that can carry a user profile ID

User profiles work on [Claude in Amazon Bedrock (`bedrock-mantle`)](https://platform.claude.com/docs/en/build-with-claude/claude-in-amazon-bedrock). On [Claude on Amazon Bedrock (`bedrock-runtime`)](https://platform.claude.com/docs/en/build-with-claude/claude-on-amazon-bedrock-legacy), they work with the Messages API, `InvokeModel`, and `Converse`, including streaming.

Every model accepts a user profile ID except Claude Opus 4.1. Leave the ID out of requests for that model, because a request that carries it can fail with a `400`. Leave it out of batch inference jobs as well. Requests without the ID aren’t attributed to an end customer.
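One way to apply both exceptions is a single check that runs before you add the ID. This minimal sketch assumes that Claude Opus 4.1 model IDs contain `claude-opus-4-1`. The function name `can_carry_user_profile_id` is hypothetical.

```python
# Assumption: Claude Opus 4.1 model IDs contain this substring.
UNSUPPORTED_MODEL_MARKER = "claude-opus-4-1"


def can_carry_user_profile_id(model_id: str, *, batch: bool = False) -> bool:
    """Hypothetical check for whether a Bedrock request should include the ID."""
    if batch:
        # Batch inference jobs go without the ID.
        return False
    # Claude Opus 4.1 requests that carry the ID can fail with a 400.
    return UNSUPPORTED_MODEL_MARKER not in model_id


body = {"model": "anthropic.claude-opus-5-5", "max_tokens": 1024}
if can_carry_user_profile_id(body["model"]):
    body["user_profile_id"] = "uprof_011CZkZCu8hGbp5mYRQgUmz9"
```

A substring match only works when the identifier you pass includes the model name. If you address models through an identifier that doesn’t, map it to the underlying model before you run the check.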

### Send the ID in the request body

Amazon Bedrock doesn’t read the `anthropic-user-profile-id` header, so a request that carries the ID only in the header isn’t attributed. Don’t rely on an error response to tell you that attribution failed. The SDK client for the Claude API puts the ID in the header, so don’t use that client for Amazon Bedrock.

Send the ID in a top-level `user_profile_id` field of the request body. The [latest SDK client for `bedrock-mantle`](https://platform.claude.com/docs/en/build-with-claude/claude-in-amazon-bedrock#install-an-sdk) puts it there when you pass the user profile argument:

<CodeGroup exclude="shell:CLI">
  ```bash cURL
  curl https://bedrock-mantle.us-east-1.api.aws/anthropic/v1/messages \
    --aws-sigv4 "aws:amz:us-east-1:bedrock-mantle" \
    -u "$AWS_ACCESS_KEY_ID:$AWS_SECRET_ACCESS_KEY" \
    -H "x-amz-security-token: $AWS_SESSION_TOKEN" \
    -H "content-type: application/json" \
    -H "anthropic-version: 2026-10-21" \
    -d '{
      "model": "anthropic.claude-opus-5-5",
      "max_tokens": 1024,
      "user_profile_id": "uprof_011CZkZCu8hGbp5mYRQgUmz9",
      "messages": [{"role": "user", "content": "Hello, Claude"}]
    }'
  ```

  <CodeGroupItem language="CLI">
    The `ant` CLI doesn’t sign requests for the `bedrock-mantle` endpoint. Use cURL or the SDK.
  </CodeGroupItem>

  ```python Python
  from anthropic import AnthropicBedrockMantle

  client = AnthropicBedrockMantle(aws_region="us-east-1")

  message = client.messages.create(
      model="anthropic.claude-opus-5-5",
      max_tokens=1024,
      messages=[{"role": "user", "content": "Hello, Claude"}],
      user_profile_id="uprof_011CZkZCu8hGbp5mYRQgUmz9",
  )

  print(message)
  ```

  ```typescript TypeScript
  import { AnthropicBedrockMantle } from "@anthropic-ai/bedrock-sdk";

  const client = new AnthropicBedrockMantle({ awsRegion: "us-east-1" });

  const message = await client.messages.create({
    model: "anthropic.claude-opus-5-5",
    max_tokens: 1024,
    messages: [{ role: "user", content: "Hello, Claude" }],
    user_profile_id: "uprof_011CZkZCu8hGbp5mYRQgUmz9"
  });

  console.log(message);
  ```

  ```csharp C#
  using Anthropic.Bedrock;
  using Anthropic.Models.Messages;

  var client = new AnthropicBedrockMantleClient(new() { AwsRegion = "us-east-1" });

  var message = await client.Messages.Create(new()
  {
      Model = "anthropic.claude-opus-5-5",
      MaxTokens = 1024,
      Messages = [new UserMessageParam { Content = "Hello, Claude" }],
      UserProfileID = "uprof_011CZkZCu8hGbp5mYRQgUmz9",
  });

  Console.WriteLine(message);
  ```

  ```go Go
  package main

  import (
  	"context"
  	"fmt"
  	"log"

  	"github.com/anthropics/anthropic-sdk-go/v2"
  	"github.com/anthropics/anthropic-sdk-go/v2/bedrock"
  )

  func main() {
  	client, err := bedrock.NewMantleClient(
  		context.Background(),
  		bedrock.MantleClientConfig{AWSRegion: "us-east-1"},
  	)
  	if err != nil {
  		log.Fatal(err)
  	}

  	message, err := client.Messages.New(context.Background(), anthropic.MessageNewParams{
  		Model:     "anthropic.claude-opus-5-5",
  		MaxTokens: 1024,
  		Messages: []anthropic.MessageParam{
  			anthropic.NewUserMessage(anthropic.NewTextBlock("Hello, Claude")),
  		},
  		UserProfileID: anthropic.String("uprof_011CZkZCu8hGbp5mYRQgUmz9"),
  	})
  	if err != nil {
  		log.Fatal(err)
  	}

  	fmt.Println(message.RawJSON())
  }
  ```

  ```java Java
  import com.anthropic.bedrock.backends.BedrockMantleBackend;
  import com.anthropic.client.AnthropicClient;
  import com.anthropic.client.okhttp.AnthropicOkHttpClient;
  import com.anthropic.models.messages.MessageCreateParams;
  import software.amazon.awssdk.regions.Region;

  void main() {
      AnthropicClient client = AnthropicOkHttpClient.builder()
          .backend(BedrockMantleBackend.builder()
              .region(Region.US_EAST_1)
              .fromEnv()
              .build())
          .build();

      var params = MessageCreateParams.builder()
          .model("anthropic.claude-opus-5-5")
          .maxTokens(1024L)
          .addUserMessage("Hello, Claude")
          .userProfileId("uprof_011CZkZCu8hGbp5mYRQgUmz9")
          .build();
      var message = client.messages().create(params);

      IO.println(message);
  }
  ```

  ```php PHP
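  <?php

  // Load the SDK through Composer's autoloader.
  require_once __DIR__ . '/vendor/autoload.php';

  use Anthropic\Bedrock\MantleClient;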

  $client = new MantleClient(awsRegion: 'us-east-1');

  $message = $client->messages->create(
      model: 'anthropic.claude-opus-5-5',
      maxTokens: 1024,
      messages: [['role' => 'user', 'content' => 'Hello, Claude']],
      userProfileID: 'uprof_011CZkZCu8hGbp5mYRQgUmz9',
  );

  echo json_encode($message, JSON_PRETTY_PRINT), PHP_EOL;
  ```

  ```ruby Ruby
  require "anthropic"

  client = Anthropic::BedrockMantleClient.new(aws_region: "us-east-1")

  message = client.messages.create(
    model: "anthropic.claude-opus-5-5",
    max_tokens: 1024,
    messages: [{ role: "user", content: "Hello, Claude" }],
    user_profile_id: "uprof_011CZkZCu8hGbp5mYRQgUmz9"
  )

  puts message
  ```

  ```rust Rust
  use anthropic::{
      platforms::bedrock_mantle,
      types::messages::{MessageCreateParams, MessageParam},
  };

  #[tokio::main]
  async fn main() -> anthropic::Result<()> {
      let client = bedrock_mantle::ClientBuilder::from_env()
          .region("us-east-1")
          .build()?;

      let question = MessageParam::user("Hello, Claude");
      let params = MessageCreateParams::builder()
          .model("anthropic.claude-opus-5-5")
          .max_tokens(1024)
          .messages([question])
          .user_profile_id("uprof_011CZkZCu8hGbp5mYRQgUmz9")
          .build();
      let message = client.messages().create(&params).await?;

      println!("{message:#?}");
      Ok(())
  }
  ```
</CodeGroup>

If you call Amazon Bedrock another way, send the ID as follows:

* **The SDK client for `bedrock-runtime`:** The latest version of `AnthropicBedrock` (C#: `AnthropicBedrockClient`; Go: `bedrock.WithLoadDefaultConfig()`; Java: `BedrockBackend`; PHP: `Bedrock\Client`; Ruby: `Anthropic::BedrockClient`; Rust: `bedrock::Client`), from the same [SDK package for Amazon Bedrock](https://platform.claude.com/docs/en/build-with-claude/claude-in-amazon-bedrock#install-an-sdk), takes the ID the same way. Before you upgrade, check [which models need an earlier SDK version](https://platform.claude.com/docs/en/build-with-claude/claude-on-amazon-bedrock-legacy). An earlier version leaves the request unattributed unless you [add the ID yourself](https://platform.claude.com/docs/en/manage-claude/user-profiles/platforms#if-you-use-an-earlier-sdk-on-bedrock-runtime).
* **`InvokeModel`:** Put `user_profile_id` at the top level of the body.
* **`Converse`:** Put `user_profile_id` in the body’s `additionalModelRequestFields` object.
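To show how the last two placements differ, this minimal sketch builds keyword arguments in the shape that boto3’s `invoke_model` and `converse` methods take. It assumes the `anthropic_version` value `bedrock-2023-05-31`, so check that value for your model. The helper names are hypothetical.

```python
import json


def invoke_model_kwargs(model_id: str, prompt: str, user_profile_id: str) -> dict:
    """Hypothetical helper: the ID is a top-level field of the JSON body."""
    body = {
        # Assumption: confirm this version string for your model.
        "anthropic_version": "bedrock-2023-05-31",
        "max_tokens": 1024,
        "user_profile_id": user_profile_id,
        "messages": [{"role": "user", "content": prompt}],
    }
    return {
        "modelId": model_id,
        "contentType": "application/json",
        "body": json.dumps(body),
    }


def converse_kwargs(model_id: str, prompt: str, user_profile_id: str) -> dict:
    """Hypothetical helper: the ID goes in additionalModelRequestFields."""
    return {
        "modelId": model_id,
        "messages": [{"role": "user", "content": [{"text": prompt}]}],
        "inferenceConfig": {"maxTokens": 1024},
        "additionalModelRequestFields": {"user_profile_id": user_profile_id},
    }
```

With a boto3 `bedrock-runtime` client, you would unpack the result into the call, for example `client.converse(**converse_kwargs(model_id, prompt, user_profile_id))`.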

## If you use Claude Platform on AWS

* **Where you create user profiles:** In your organization on [Claude Platform on AWS](https://platform.claude.com/docs/en/build-with-claude/claude-platform-on-aws), using that platform’s base URL and authentication. The calling principal needs the [user profile IAM actions](https://platform.claude.com/docs/en/api/claude-platform-on-aws-iam-actions#user-profiles).
* **What you link first:** Nothing, if you create the user profiles in this organization. If another organization created them, see [If a request returns a `400`](https://platform.claude.com/docs/en/manage-claude/user-profiles/attribute-requests#if-a-request-returns-a-400).
* **Where the ID goes:** In the `anthropic-user-profile-id` header, which the SDK’s [user profile argument](https://platform.claude.com/docs/en/manage-claude/user-profiles/attribute-requests#attribute-each-request) sets.
* **Restrictions and bans:** The enforcement fields don’t always report them. For what these fields show, see [Manage user profiles on Claude Platform on AWS](https://platform.claude.com/docs/en/manage-claude/user-profiles/manage-profiles#if-you-use-claude-platform-on-aws).
* **ZDR for end customers:** You accept the **Platform Zero Data Retention terms** in the Verification Portal. See [how to open the portal on your platform](https://platform.claude.com/docs/en/manage-claude/user-profiles/check-eligibility#accept-the-terms).
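If you call the platform without an SDK, you set the header yourself. This minimal sketch builds an unauthenticated request to show where the ID goes. It assumes the Messages API path is `/v1/messages` under the platform’s base URL, and that you supply any other required headers. The names `build_messages_request` and `platform_headers` are hypothetical.

```python
import json
import urllib.request


def build_messages_request(
    base_url: str,
    platform_headers: dict[str, str],
    body: dict,
    user_profile_id: str,
) -> urllib.request.Request:
    """Hypothetical helper: carry the ID in a header and leave the body unchanged."""
    headers = {
        "content-type": "application/json",
        **platform_headers,  # Version and other headers the platform requires.
        "anthropic-user-profile-id": user_profile_id,
    }
    return urllib.request.Request(
        # Assumption: the Messages API is at /v1/messages under the base URL.
        url=f"{base_url.rstrip('/')}/v1/messages",
        data=json.dumps(body).encode("utf-8"),
        headers=headers,
        method="POST",
    )
```

The sketch leaves out authentication, so add the platform’s credentials or request signature before you send the request.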

## If you use Claude Models on Google Cloud (Anthropic managed)

* **Where you create user profiles:** In your organization on [Claude Models on Google Cloud (Anthropic managed)](https://platform.claude.com/docs/en/build-with-claude/claude-models-on-google-cloud/anthropic-managed). Authenticate with Google Cloud credentials, not an API key. Use the latest version of the [SDK client for Claude Models on Google Cloud (Anthropic managed)](https://platform.claude.com/docs/en/build-with-claude/claude-models-on-google-cloud/anthropic-managed#install-an-sdk) or the [organization-level base URL](https://platform.claude.com/docs/en/build-with-claude/claude-models-on-google-cloud/anthropic-managed#making-requests).
* **What you link first:** Nothing, if you create the user profiles in this organization. If another organization created them, see [If a request returns a `400`](https://platform.claude.com/docs/en/manage-claude/user-profiles/attribute-requests#if-a-request-returns-a-400).
* **Where the ID goes:** In the `anthropic-user-profile-id` header, which the SDK’s [user profile argument](https://platform.claude.com/docs/en/manage-claude/user-profiles/attribute-requests#attribute-each-request) sets.
* **ZDR for end customers:** You accept the **Platform Zero Data Retention terms** in the Verification Portal. See [how to open the portal on your platform](https://platform.claude.com/docs/en/manage-claude/user-profiles/check-eligibility#accept-the-terms).

## If you use Claude Models on Google Cloud (Google managed)

* **Where you create user profiles:** In an organization on the Claude API, unless you [create them on Claude Platform on AWS instead](https://platform.claude.com/docs/en/manage-claude/user-profiles/platforms#if-you-create-profiles-on-claude-platform-on-aws).
* **What you link first:** Each Google Cloud project that sends user profile IDs to Claude Models on Google Cloud (Google managed). If you offer ZDR, see [Keep ZDR off a Google Cloud project](https://platform.claude.com/docs/en/manage-claude/user-profiles/check-eligibility#keep-zdr-off-a-google-cloud-project) before you link a project for end customers who aren’t eligible. [Link each project](https://platform.claude.com/docs/en/manage-claude/user-profiles-verification-portal#link-an-aws-account-or-google-cloud-project) to the organization that creates your user profiles. Then, tell your Anthropic account team which projects you linked.
* **Where the ID goes:** In the `anthropic-user-profile-id` header, not in the request body.

With an SDK, use the latest version of the [SDK client for Claude Models on Google Cloud (Google managed)](https://platform.claude.com/docs/en/build-with-claude/claude-models-on-google-cloud/google-managed#install-an-sdk-for-accessing-vertex-ai), which you create with `AnthropicVertex` (C#: `AnthropicVertexClient`; Go: `vertex.WithGoogleAuth()`; Java: `VertexBackend`; PHP: `Anthropic\Vertex\Client`; Ruby: `Anthropic::VertexClient`; Rust: `vertex::Client`). Pass the ID in its [user profile argument](https://platform.claude.com/docs/en/manage-claude/user-profiles/attribute-requests#attribute-each-request), and the client sends the header.
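In Python, that call might look like the following minimal sketch. It assumes the argument is named `user_profile_id`, as it is in the Python sample for Amazon Bedrock. The function name `ask_as_end_customer` is hypothetical.

```python
from typing import TYPE_CHECKING

if TYPE_CHECKING:
    # Imported only for type checkers. The caller creates the client.
    from anthropic import AnthropicVertex


def ask_as_end_customer(
    client: "AnthropicVertex", model: str, user_profile_id: str, prompt: str
):
    """Hypothetical helper: send one request attributed to an end customer."""
    return client.messages.create(
        model=model,
        max_tokens=1024,
        messages=[{"role": "user", "content": prompt}],
        # Assumption: the argument name matches the Bedrock sample.
        # The client sends this value as the anthropic-user-profile-id header.
        user_profile_id=user_profile_id,
    )
```

Create the client with `AnthropicVertex(project_id=..., region=...)`, using a project that you linked.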

A new user profile can take a minute or more to reach Claude Models on Google Cloud (Google managed), so create it when the end customer signs up rather than right before their first request.
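One way to follow that order is to create the user profile only in your sign-up path and only look it up in your request path. In this minimal sketch, `ProfileStore` is hypothetical, `create_profile` stands in for your call that creates a user profile and returns its ID, and a dictionary stands in for your database.

```python
from collections.abc import Callable


class ProfileStore:
    """Hypothetical store that maps each end customer to one user profile ID."""

    def __init__(self, create_profile: Callable[[str], str]) -> None:
        # Stand-in for your call that creates a profile and returns its ID.
        self._create_profile = create_profile
        # Stand-in for a database table keyed by your own customer ID.
        self._ids: dict[str, str] = {}

    def on_signup(self, customer_id: str) -> str:
        """Create the profile early so it has time to reach the platform."""
        if customer_id not in self._ids:
            self._ids[customer_id] = self._create_profile(customer_id)
        return self._ids[customer_id]

    def id_for_request(self, customer_id: str) -> str:
        """Look up the ID without creating one. Raises KeyError if it's missing."""
        return self._ids[customer_id]
```

Keying the store by end customer alone, not by end customer and platform, also keeps one ID per end customer across platforms.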

## If you use Microsoft Foundry

The following details are for deployments of [Claude in Microsoft Foundry](https://platform.claude.com/docs/en/build-with-claude/claude-in-microsoft-foundry) that are [hosted on Anthropic](https://platform.claude.com/docs/en/build-with-claude/claude-in-microsoft-foundry#hosting-options). If your deployment is hosted on Azure, contact your Anthropic account team before you send user profile IDs.

* **Where you create user profiles:** In an organization on the Claude API. The `/v1/user_profiles` endpoints aren’t available on Microsoft Foundry.
* **What you link first:** The organization that holds your Foundry resource. To link it, send your Anthropic account team your Foundry resource’s Azure tenant ID and the ID of the organization that creates your user profiles. Then, wait for them to confirm the link.
* **Where the ID goes:** In the `anthropic-user-profile-id` header once the link exists. Until then, a request that carries the ID of a user profile from your Claude API organization returns a `400`.
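To ship the code before the link exists, you could gate the header on your own configuration. This minimal sketch assumes two hypothetical settings that you maintain yourself: `hosted_on_anthropic` and `link_confirmed`, which you turn on after your account team confirms the link. The function name is hypothetical as well.

```python
def foundry_attribution_headers(
    user_profile_id: str, *, hosted_on_anthropic: bool, link_confirmed: bool
) -> dict[str, str]:
    """Hypothetical helper: return the extra headers for a Foundry request."""
    if not hosted_on_anthropic:
        # Azure-hosted deployments: contact your account team first.
        return {}
    if not link_confirmed:
        # Sending the ID before the link exists returns a 400.
        return {}
    return {"anthropic-user-profile-id": user_profile_id}
```

While the function returns no headers, requests go out without a user profile ID, so nothing ties them to an end customer.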

## Rules and special cases

### If you create user profiles on Claude Platform on AWS for another platform

On Claude Models on Google Cloud (Google managed) and Amazon Bedrock, you can create your user profiles in an organization on Claude Platform on AWS instead of an organization on the Claude API. However, user profiles on Claude Platform on AWS [don’t always report restrictions or bans](https://platform.claude.com/docs/en/manage-claude/user-profiles/platforms#claude-platform-on-aws).

### If you use an earlier SDK on `bedrock-runtime`

If you used the commands in [Install an SDK for accessing Bedrock](https://platform.claude.com/docs/en/build-with-claude/claude-on-amazon-bedrock-legacy#install-an-sdk-for-accessing-bedrock), you might have an earlier SDK version, which leaves requests unattributed. With that version, add `user_profile_id` to the request body yourself, using `extra_body` (Ruby: `request_options: {extra_body: {...}}`; TypeScript: `body`; PHP: `extraBodyParams`; Java: `.putAdditionalBodyProperty()`; Go: `option.WithJSONSet()`; C#: `MessageCreateParams.FromRawUnchecked()`; Rust: `.extra_field()`). Leave the rest of the body as it is, because the SDK builds the URL from the body’s `model` field and, if you stream, `stream: true`. In the TypeScript and C# SDKs, that option replaces the whole body, so include every field of the request along with `user_profile_id`.
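In Python, the workaround might look like the following minimal sketch, which adds only the one field through `extra_body`. The function name `create_attributed_message` is hypothetical, and the caller supplies the client and model ID.

```python
from typing import TYPE_CHECKING

if TYPE_CHECKING:
    # Imported only for type checkers. The caller creates the client.
    from anthropic import AnthropicBedrock


def create_attributed_message(
    client: "AnthropicBedrock", model: str, user_profile_id: str, prompt: str
):
    """Hypothetical helper for an earlier SDK version on bedrock-runtime."""
    return client.messages.create(
        model=model,  # The SDK builds the request URL from this value.
        max_tokens=1024,
        messages=[{"role": "user", "content": prompt}],
        # Add only the ID, so the other body fields stay as the SDK built them.
        extra_body={"user_profile_id": user_profile_id},
    )
```

Create the client with `AnthropicBedrock(aws_region="us-east-1")`, or the Region you use.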

### If you need to move or add a link

The Verification Portal rejects an account or project that’s already linked to another organization, and it limits how many accounts or projects you can link. To move a link or raise the limit, contact your Anthropic account team.

### How each platform checks the ID

Some platforms check the ID on every request. For which ones, and what they return, see [If a request returns a `400`](https://platform.claude.com/docs/en/manage-claude/user-profiles/attribute-requests#if-a-request-returns-a-400).

Claude Models on Google Cloud (Google managed) rejects a malformed ID with a `400`. So does Amazon Bedrock on the [requests that can carry a user profile ID](https://platform.claude.com/docs/en/manage-claude/user-profiles/platforms#amazon-bedrock-models). Both platforms can refuse requests for a user profile that has an open [restriction or ban](https://platform.claude.com/docs/en/manage-claude/user-profiles/manage-profiles#check-whether-anthropic-has-restricted-or-banned-a-profile). On these two platforms, a successful response doesn’t confirm that the ID matches one of your user profiles. Send only the IDs of user profiles you created, and send them only from accounts and projects you linked.
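Because a successful response doesn’t confirm a match, you could check both conditions in your own code before each request. This minimal sketch assumes that you keep your own records of the IDs you created and the accounts or projects you linked. All names in it are hypothetical.

```python
def check_attribution(
    user_profile_id: str,
    sender: str,
    created_ids: set[str],
    linked_senders: set[str],
) -> str:
    """Hypothetical guard: return the ID only if your records allow sending it.

    sender is the AWS account ID or Google Cloud project ID making the request.
    """
    if user_profile_id not in created_ids:
        raise ValueError(f"Unknown user profile ID: {user_profile_id}")
    if sender not in linked_senders:
        raise ValueError(f"Account or project is not linked: {sender}")
    return user_profile_id
```

The guard catches mistyped IDs and unlinked senders, but it can’t see restrictions or bans, so still handle refused requests.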