---
title: Examples of promptable and non-promptable offerings
url: https://platform.claude.com/docs/en/manage-claude/user-profiles/promptable-offerings/examples
description: Typical promptable and non-promptable offerings, plus similar products that get different classifications.
---

Each example here is a typical version of its product, classified with the test in [Promptable and non-promptable offerings](https://platform.claude.com/docs/en/manage-claude/user-profiles/promptable-offerings). Your product might work differently, so classify it by what your end customers can do.

## Promptable offerings

| Offering | What end customers can do | What they get back |
| ----- | ----- | ----- |
| Coding assistant | Describe any feature, fix, or script | Code and explanations |
| General-purpose assistant | Ask anything, including in an assistant built for one profession | Claude’s answers as written |
| Model gateway or resold API access | Send their own prompts | Claude’s responses, passed through |
| Agent or app builder | Write instructions for agents of their own | Whatever those agents produce |
| Open-ended drafting tool | Request a document, then direct edits to any part of it | Text on any subject they steer it to |
| Video generator | Describe any scene | A video of whatever they described |
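
These offerings share a pattern: end customers write in their own words, and what comes back follows wherever they steer it. The following minimal sketch shows that pattern for the gateway and assistant rows. All names in it, including `call_model`, `fake_model`, and the accountant framing, are hypothetical, and `call_model` stands in for however you call Claude.

```python
from typing import Callable

# Hypothetical stand-in for your call to Claude: prompt in, reply text out.
ModelCall = Callable[[str], str]


def gateway(customer_prompt: str, call_model: ModelCall) -> str:
    """Forward the end customer's prompt and pass the reply through unchanged."""
    return call_model(customer_prompt)


def accountant_assistant(question: str, call_model: ModelCall) -> str:
    """Add a profession-specific framing (hypothetical), then return the reply as written."""
    prompt = f"You assist accountants.\n\n{question}"
    # Nothing checks or narrows the reply before the end customer sees it.
    return call_model(prompt)


def fake_model(prompt: str) -> str:
    """Hypothetical stub that echoes the prompt so the sketch runs offline."""
    return f"reply to: {prompt}"


print(gateway("Write a poem", fake_model))  # reply to: Write a poem
```

The framing in `accountant_assistant` changes the prompt, but the end customer still asks anything and still gets Claude’s answer as written.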

## Non-promptable offerings

| Offering | What end customers can do | What they get back | Reason |
| ----- | ----- | ----- | ----- |
| Product descriptions | Browse a catalog | Descriptions written from your product data | Fixed output |
| Expense categorization | Submit a transaction | A category from your list | Fixed output |
| Meeting recap | Hold a meeting | A summary of the meeting | Limited instructions |
| Retail shopping assistant | Describe what they want in their own words | Matching listings from your catalog | Limited output |
| Travel search | Describe a trip in their own words | Hotels or flights from your inventory | Limited output |
| Airline support assistant | Ask a question in their own words | Answers drawn only from your flight data, policies, and their bookings | Limited output, with each answer checked against those sources before display and other requests declined |
| Fraud check | Make a purchase | “Approved” or “declined” | Limited instructions and output |
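
One way to get fixed or limited output is to treat Claude’s reply as a selection from data you control, and never display the reply itself. The following minimal sketch does this for the expense categorization and retail shopping rows. The category list, catalog, prompts, fallback value, and function names are all hypothetical, and `call_model` stands in for however you call Claude.

```python
from typing import Callable

# Hypothetical stand-in for your call to Claude: prompt in, reply text out.
ModelCall = Callable[[str], str]

# Hypothetical data that you control.
CATEGORIES = {"travel", "meals", "software", "uncategorized"}
CATALOG = {"sku-1": "Trail running shoes", "sku-2": "Rain jacket"}


def categorize_expense(transaction: str, call_model: ModelCall) -> str:
    """Fixed output: the result is always a category from your list."""
    prompt = f"Reply with one of {sorted(CATEGORIES)}.\nTransaction: {transaction}"
    reply = call_model(prompt).strip().lower()
    # Any reply outside the list falls back to a value you chose.
    return reply if reply in CATEGORIES else "uncategorized"


def find_listings(request: str, call_model: ModelCall) -> list[str]:
    """Limited output: free-form request in, only catalog listings out."""
    prompt = (
        f"Catalog: {CATALOG}\n"
        f"Reply with comma-separated IDs that match this request: {request}"
    )
    ids = [part.strip() for part in call_model(prompt).split(",")]
    # Drop duplicates and unknown IDs, then return your own listing text.
    return [CATALOG[sku] for sku in dict.fromkeys(ids) if sku in CATALOG]


# The lambdas are stubs that return canned replies so the sketch runs offline.
print(categorize_expense("Taxi, $40", lambda p: " Travel\n"))  # travel
print(categorize_expense("Write a poem", lambda p: "Roses are red"))  # uncategorized
print(find_listings("something for rain", lambda p: "sku-2, sku-9"))  # ['Rain jacket']
```

In both functions, the limit is enforced in code after the model replies, so it holds even when the reply ignores the prompt.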

## Similar products, different classifications

Small product decisions can change an offering’s classification.

| Product | Non-promptable | Promptable |
| ----- | ----- | ----- |
| Support assistant | If it answers only from your help content and declines everything else | If end customers can also have it write code or an essay |
| Domain or company-data assistant | Only if it answers solely from sources you control, checks each reply against them, and declines everything else | If end customers can ask in their own words and get Claude’s answers as written, even when the assistant covers one field or only their company’s documents |
| Meeting recap | If only you write the instructions, and end customers can’t add to or change them | If end customers can get open-ended output by tailoring the instructions in their own words, prompting edits to the recap, or opening a chat |
| Shopping assistant | If it returns catalog listings | If it returns Claude’s unrestricted replies alongside catalog listings |
| Document or podcast summarizer | If it summarizes whatever the end customer links to and nothing else | If an end customer can put instructions in the file or episode, and Claude follows them |
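
To see how small the difference can be, compare two versions of a support assistant that send the same prompt. This minimal sketch assumes an exact-match check against help passages, which is one deliberately strict way to check a reply against your sources. The passages, decline message, and function names are hypothetical, and `call_model` stands in for however you call Claude.

```python
from typing import Callable

# Hypothetical stand-in for your call to Claude: prompt in, reply text out.
ModelCall = Callable[[str], str]

# Hypothetical help content and decline message that you control.
HELP_PASSAGES = [
    "You can reset your password from the Settings page.",
    "Refunds are issued to the original payment method.",
]
DECLINE = "I can only answer questions covered by our help content."


def build_prompt(question: str) -> str:
    """Ask for one help passage, quoted exactly."""
    passages = "\n".join(HELP_PASSAGES)
    return f"Quote the passage that answers the question.\n{passages}\nQuestion: {question}"


def checked_support(question: str, call_model: ModelCall) -> str:
    """Show a reply only if it exactly matches a help passage; decline the rest."""
    reply = call_model(build_prompt(question)).strip()
    return reply if reply in HELP_PASSAGES else DECLINE


def unchecked_support(question: str, call_model: ModelCall) -> str:
    """Use the same prompt, but return the reply as written."""
    return call_model(build_prompt(question))


def off_topic_model(prompt: str) -> str:
    """Hypothetical stub that answers outside the help content."""
    return "Here is your essay."


print(checked_support("Write an essay", off_topic_model))  # prints DECLINE
print(unchecked_support("Write an essay", off_topic_model))  # Here is your essay.
```

The two versions differ only in what happens after the model replies: `checked_support` can return nothing but help content or a decline, while `unchecked_support` returns whatever the end customer gets the model to write.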

## More reference

<CardGroup cols={2}>
  <Card title="Guardrails that make an offering non-promptable" icon="shield" href="https://platform.claude.com/docs/en/manage-claude/user-profiles/promptable-offerings/guardrails">
    Enforce the limits of a non-promptable offering.
  </Card>
</CardGroup>

## Related topics

<CardGroup cols={2}>
  <Card title="Requirements for promptable and non-promptable offerings" icon="list" href="https://platform.claude.com/docs/en/manage-claude/user-profiles/promptable-offerings/requirements">
    What each classification requires.
  </Card>
</CardGroup>